# Connectors

## How tool references work

Plugin files use `~~category` as a placeholder for whatever tool the user connects in that category. This plugin uses Common Room as its primary data source, but some workflows also benefit from optional calendar and conversation intelligence integrations.

## Connectors for this plugin

| Category | Placeholder | Included servers | Other options |
|----------|-------------|-----------------|---------------|
| Calendar | `~~calendar` | Google Calendar (via MCP) | Outlook / Microsoft 365 Calendar |
| Conversation intelligence | `~~conversation intelligence` | Zoom (via MCP) | Gong |

## Common Room MCP

The Common Room MCP server (`mcp.commonroom.io/mcp`) is the primary data source for all skills and commands in this plugin. It is listed in `.mcp.json` and must be connected and authenticated for the plugin to function.
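
The sketch below shows one way to check that the server is listed in the config. The `mcpServers` layout, the `common-room` key, the `type` and `url` fields, and the `https://` scheme are assumptions about what `.mcp.json` contains, and `has_common_room` is a hypothetical helper.

```python
import json
from urllib.parse import urlparse

# Assumption: this layout and key name are illustrative, not the shipped file.
EXAMPLE_MCP_JSON = """
{
  "mcpServers": {
    "common-room": {"type": "http", "url": "https://mcp.commonroom.io/mcp"}
  }
}
"""


def has_common_room(config_text: str) -> bool:
    """Hypothetical helper: report whether any entry points at Common Room."""
    servers = json.loads(config_text).get("mcpServers", {})
    for server in servers.values():
        # Entries without a URL parse to an empty hostname and are skipped.
        url = urlparse(server.get("url", ""))
        if url.hostname == "mcp.commonroom.io" and url.path.rstrip("/") == "/mcp":
            return True
    return False


print(has_common_room(EXAMPLE_MCP_JSON))  # True
```

This check only confirms that the entry exists; it does not verify that the server is connected or authenticated.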

## Calendar (Optional)

The `~~calendar` connector is used in two skills:
- **call-prep**: to automatically pull attendee names from upcoming meetings
- **weekly-prep-brief**: to fetch all external meetings scheduled in the next 7 days

The calendar connector is optional: if no calendar is connected, both skills ask the user to enter meeting details manually.
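
The **weekly-prep-brief** lookup and its fallback could be sketched as follows. `Meeting`, `weekly_meetings`, `fetch_calendar`, `ask_user`, and the sample data are hypothetical, and treating a meeting as external when any attendee's email is outside the user's domain is an assumption.

```python
from dataclasses import dataclass
from datetime import datetime, timedelta
from typing import Callable, Optional


@dataclass
class Meeting:
    """Hypothetical meeting record."""
    title: str
    start: datetime
    attendees: list[str]  # attendee email addresses


def weekly_meetings(
    fetch_calendar: Optional[Callable[[], list[Meeting]]],
    ask_user: Callable[[], list[Meeting]],
    now: datetime,
    own_domain: str,
) -> list[Meeting]:
    # No calendar connected: fall back to details entered by the user.
    if fetch_calendar is None:
        return ask_user()
    end = now + timedelta(days=7)
    suffix = "@" + own_domain.lower()
    # Assumption: "external" means at least one attendee outside own_domain.
    return [
        meeting
        for meeting in fetch_calendar()
        if now <= meeting.start < end
        and any(not a.lower().endswith(suffix) for a in meeting.attendees)
    ]


# Hypothetical sample data.
now = datetime(2025, 1, 6, 9, 0)
calendar = [
    Meeting("Standup", now + timedelta(days=1), ["ana@example.com"]),
    Meeting("Demo", now + timedelta(days=2), ["ana@example.com", "li@example.org"]),
    Meeting("Renewal", now + timedelta(days=10), ["li@example.org"]),
]
external = weekly_meetings(lambda: calendar, lambda: [], now, "example.com")
print([meeting.title for meeting in external])  # ['Demo']
```

Both paths return the same type, so the rest of the brief would not need to know where the meetings came from.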

To connect a calendar, install and authenticate a compatible calendar MCP server. The plugin detects and uses it automatically when it is available.

## Conversation Intelligence (Optional)

The **call-prep** skill uses the `~~conversation intelligence` connector to log a call's outcomes from its transcript and analysis. If no such tool is connected, the skill asks the seller for notes instead.
