# Common Room Plugin

Go-to-market (GTM) workflows powered by Common Room: account research, contact research, call prep and follow-up, personalized outreach, prospecting, account and champion watchlists, contact actions, manager reporting, ROI attribution, and weekly briefings.

## Overview

This plugin connects Claude to Common Room's MCP server and equips it with ten skills covering the most common rep workflows. Every output is grounded in real Common Room signal data — 1st-party product signals, 2nd-party community signals, 3rd-party intent signals, and research from RoomieAI and Spark.

## Contact Data and Opt-Out

Contact data comes from the tools your workspace connects to Common Room (CRM, product, community, website) and from Common Room's enrichment and Prospector data. Common Room processes data from your connected tools on your company's behalf, under its agreement with your company. The basis for enrichment and Prospector data is Common Room's legitimate interests in providing business contact data, whether it comes from licensed vendor datasets or publicly available sources. See the [Privacy Notice](https://www.commonroom.io/privacy-policy/).

Common Room aggregates data from multiple third-party data vendors and publicly available sources. These vendors provide commercially licensed datasets covering professional contact information.

Individuals whose data appears in Common Room's enrichment database have the right, under applicable privacy laws, to request deletion from that database. They can submit a request to opt out of the sale of their data through this [Zoom Common Room data subject rights request form](https://zoom.us/dsar-form). In California, individuals can use the state's [Delete Request and Opt-Out Platform (DROP)](https://privacy.ca.gov/drop/) to submit a single deletion request that covers all registered companies, including Common Room.

## Requirements

- **Common Room MCP** (`mcp.commonroom.io/mcp`) must be connected and authenticated. This is the primary data source for all plugin functionality.
- **Calendar connector** (optional): enables automatic meeting lookup in `call-prep` and `weekly-prep-brief`. Without one, both skills ask you for meeting details instead.
- **Conversation intelligence connector** (optional): provides Zoom or Gong transcripts for logging calls in `call-prep`. Without one, the skill asks for your notes.
- **Allowed actions**: a workspace admin must turn on sequence enrollment, call lists, and CRM export under Settings → OAuth clients → Allowed actions.
- **Salesforce opportunities**: `roi-attribution` needs opportunities mapped into Common Room.
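
The required-versus-optional rules for `call-prep` can be sketched in a few lines of Python. This is only an illustration of the fallback behavior, not the plugin's code: `Workspace`, its fields, and `call_prep_sources` are hypothetical names.

```python
from dataclasses import dataclass


@dataclass
class Workspace:
    """Hypothetical record of which connectors are available."""
    common_room: bool          # required
    calendar: bool = False     # optional
    transcripts: bool = False  # optional (Zoom or Gong)


def call_prep_sources(ws: Workspace) -> dict:
    """Hypothetical helper: pick where each call-prep input comes from."""
    if not ws.common_room:
        # Common Room is the primary data source, so there is no fallback.
        raise RuntimeError("Connect and authenticate the Common Room MCP server first")
    return {
        "meetings": "calendar" if ws.calendar else "ask user",
        "call_log": "transcript" if ws.transcripts else "user notes",
    }


print(call_prep_sources(Workspace(common_room=True, calendar=True)))
# {'meetings': 'calendar', 'call_log': 'user notes'}
```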

## Skills

Skills are triggered conversationally. Describe what you want, and Claude loads the right skill automatically.

| Skill | Trigger phrases |
|-------|----------------|
| `account-research` | "Research [company]", "tell me about [domain]", "who's on the buying committee at [company]" |
| `contact-research` | "Who is [name]", "look up [email]", "research [contact]", "is [name] a warm lead" |
| `call-prep` | "Prep me for my call with [company]", "log my call with [company]", "what came out of my call" |
| `compose-outreach` | "Draft outreach to [person]", "write an email to [name]", "compose a message for [contact]" |
| `prospect` | "Find companies that match [criteria]", "build a prospect list", "qualify this attendee list" |
| `watchlist` | "What changed on my accounts", "which of our champions changed jobs", "what should I work on today" |
| `contact-actions` | "Put everyone who [signal] into [sequence]", "push [segment] to the call list", "did that go through" |
| `manager-report` | "How's my team doing", "prep me for a 1:1 with [rep]", "which plays did my team work" |
| `roi-attribution` | "How much closed-won have we had since [date]", "did the [play] lead to pipeline" |
| `weekly-prep-brief` | "Weekly prep brief", "prepare my week", "what calls do I have this week" |

## Commands

Two commands cover complex workflows that benefit from explicit invocation:

| Command | Description |
|---------|-------------|
| `/generate-account-plan <company>` | Generates a comprehensive strategic account plan with stakeholder mapping, engagement analysis, opportunities, risks, and action items |
| `/weekly-brief [date range]` | Generates a full weekly prep briefing (defaults to the next 7 days) |

## What Each Skill Produces

**Account Research**: Handles four patterns (full overviews, targeted field questions, honest sparse-data responses, and MCP data combined with LLM reasoning). Includes web search for recent news. Automatically scopes to "My Segments." Uses Prospector to find companies not yet in Common Room, and maps the buying committee with candidates for the gaps.

**Contact Research**: Looks up a contact by email or by name and company. Returns identity, CRM fields, scores, website visits, activity history, Spark analyses, and conversation starters. Uses Prospector to find people not yet in Common Room by name and company.

**Call Prep**: Company snapshot, per-attendee profiles, signal highlights, tailored talking points, likely objections, and a recommended call outcome. Prioritizes Gong/call recording activity. Calendar-aware if connected. After the call, logs activities, an account note, and role tags from the transcript or your notes.

**Compose Outreach**: Three personalized formats (email, call script, LinkedIn message) grounded in Common Room signals and web search hooks. Tailored to your company's positioning when available. Enrolls the contact in the right sequence, with RoomieAI messages you can review and edit first.

**Prospecting**: Distinguishes between net-new companies (`ProspectorCompany`) and existing accounts (`Organization`). Supports iterative refinement and lookalike search ("find companies like [X]"). Prospector firmographics fill in net-new results. You can also paste a list to qualify it against your ideal customer profile (ICP) and save the fits to a segment.
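
A minimal sketch of qualifying a pasted list, assuming the ICP is just a minimum headcount plus a set of industries and that companies are matched to existing accounts by domain. `Company`, `qualify`, and the sample data are hypothetical; the skill's actual criteria and matching may differ.

```python
from dataclasses import dataclass


@dataclass
class Company:
    """Hypothetical firmographic record."""
    domain: str
    employees: int
    industry: str


def qualify(companies, known_domains, min_employees, industries):
    """Keep ICP fits, split into existing accounts and net-new companies."""
    known = {d.lower() for d in known_domains}
    fits = {"existing": [], "net_new": []}
    for c in companies:
        # Assumed ICP: headcount threshold and industry match.
        if c.employees < min_employees or c.industry not in industries:
            continue
        # Assumption: a domain match means the account already exists.
        bucket = "existing" if c.domain.lower() in known else "net_new"
        fits[bucket].append(c.domain)
    return fits


pasted = [
    Company("acme.example", 800, "software"),
    Company("globex.example", 1200, "software"),
    Company("tiny.example", 10, "software"),
]
fits = qualify(pasted, {"acme.example"}, min_employees=200, industries={"software"})
print(fits)
# {'existing': ['acme.example'], 'net_new': ['globex.example']}
```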

**Weekly Prep Brief**: Full briefing covering every external call in the next 7 days, with a company snapshot, attendee profiles, signals, and recommended objectives per meeting.
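
One way to picture which meetings make the brief: meetings in the next 7 days that have attendees from outside your organization. The meeting fields, `external_calls`, and the sample data are hypothetical.

```python
from datetime import date, timedelta


def external_calls(meetings, my_org, today, days=7):
    """Hypothetical helper: titles of external meetings in the window, by date."""
    end = today + timedelta(days=days)
    return [
        m["title"]
        for m in sorted(meetings, key=lambda m: m["date"])
        if today <= m["date"] < end
        # External meetings have attendees from outside your organization.
        and any(a.lower() not in my_org for a in m["attendees"])
    ]


meetings = [
    {"title": "Acme intro", "date": date(2025, 3, 5),
     "attendees": ["me@us.example", "ana@acme.example"]},
    {"title": "Team sync", "date": date(2025, 3, 4),
     "attendees": ["me@us.example", "ben@us.example"]},
    {"title": "Globex renewal", "date": date(2025, 3, 12),
     "attendees": ["cy@globex.example"]},
]
my_org = {"me@us.example", "ben@us.example"}
print(external_calls(meetings, my_org, today=date(2025, 3, 3)))
# ['Acme intro']
```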

**Watchlist**: Sweeps your accounts and champions for what changed since the last check, such as intent spikes, new people engaging, buyers who left, and champions who moved to a new company. Scores each champion's new company against your ICP, ranks what to act on, and hands the follow-up to research, outreach, or Contact Actions. Works well as a scheduled run.

**Contact Actions**: Builds an audience from named contacts, a segment, a filter, or a signal, applies exclusions, and previews the count and a sample. With one approval, it enrolls the contacts in a sequence or campaign, adds them to a call list, or exports them to the CRM. It then reports results per contact, with fixes for failures.
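
A rough sketch of that exclude, preview, approve, act, report flow. `run_action` and the `approve` and `enroll` callbacks are hypothetical stand-ins, not Common Room APIs.

```python
def run_action(audience, exclusions, approve, enroll, sample_size=2):
    """Hypothetical flow: nothing is enrolled until one approval is given."""
    targets = [c for c in audience if c not in exclusions]
    if not approve(len(targets), targets[:sample_size]):
        return {}
    results = {}
    for contact in targets:
        try:
            enroll(contact)
            results[contact] = "ok"
        except ValueError as err:
            # Record the failure and continue with the remaining contacts.
            results[contact] = f"failed: {err}"
    return results


def fake_enroll(contact):
    """Hypothetical stand-in for the enrollment step."""
    if "@" not in contact:
        raise ValueError("missing email")


results = run_action(
    audience=["ana@acme.example", "ben", "cy@globex.example"],
    exclusions={"cy@globex.example"},
    approve=lambda count, sample: True,  # a real run would show this preview to you
    enroll=fake_enroll,
)
print(results)
# {'ana@acme.example': 'ok', 'ben': 'failed: missing email'}
```

Catching errors per contact keeps one bad record from blocking the rest of the audience.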

**Manager Report**: Team snapshot with totals and per-rep activity counts, 1:1 prep with coaching flags, the plays the team worked, and trends. It never scores or ranks reps. Any list in the report can become a segment.
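
A small sketch of listing activity counts without ranking anyone. The skill gets its counts from `commonroom_query_analytics`, which totals on the server, and lists per-rep raw counts in alphabetical order. `team_snapshot` and the sample values are hypothetical.

```python
def team_snapshot(total, per_rep):
    """Hypothetical helper: team total plus per-rep activity counts."""
    return {
        "total": total,
        # Sorted by name, not by count, so the order implies no ranking.
        "per_rep": dict(sorted(per_rep.items())),
    }


snapshot = team_snapshot(3, {"zoe": 2, "ana": 1})
print(snapshot)
# {'total': 3, 'per_rep': {'ana': 1, 'zoe': 2}}
```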

**ROI Attribution**: First agrees with you on definitions of pipeline, won, and "touched." Then counts Salesforce outcomes, attributes them to rep activity by account or contact, and labels correlation honestly. Can save the attributed accounts as a segment.
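
The definition of "touched" drives the result, which a minimal account-level sketch makes visible. It assumes "touched" means rep activity within a fixed number of days before the close date; `attribute`, the 90-day default, and the figures are hypothetical.

```python
from datetime import date, timedelta


def attribute(won_deals, touches, window_days=90):
    """Hypothetical helper: split closed-won amounts into touched and untouched."""
    totals = {"touched": 0, "untouched": 0}
    for deal in won_deals:
        start = deal["closed"] - timedelta(days=window_days)
        # Assumed definition: any activity on the account inside the window.
        hit = any(start <= d <= deal["closed"] for d in touches.get(deal["account"], []))
        totals["touched" if hit else "untouched"] += deal["amount"]
    return totals


deals = [
    {"account": "acme", "amount": 50_000, "closed": date(2025, 6, 30)},
    {"account": "globex", "amount": 20_000, "closed": date(2025, 6, 30)},
]
touches = {"acme": [date(2025, 6, 1)], "globex": [date(2025, 1, 15)]}

print(attribute(deals, touches))
# {'touched': 50000, 'untouched': 20000}
```

Widening `window_days` to 180 moves the second deal into "touched" without changing anything about the deal itself. A touch before a win shows correlation, not cause.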

## Setup

1. Ensure the Common Room MCP server is connected and authenticated in your Cowork settings.
2. (Optional) Connect a calendar MCP server for automatic meeting lookup in call prep and weekly briefings.
3. Install this plugin. All skills and commands are available immediately.

## User Context

All skills that scope to a user's territory automatically fetch the `Me` object from Common Room. It provides the user's profile, role, and "My Segments," so queries default to that territory. See `references/me-context.md` for details.
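
A minimal sketch of defaulting a query to "My Segments," with the segment scope removed when the user asks for a broader view. `scope_to_territory`, the `all_accounts` flag, and the sample data are hypothetical.

```python
def scope_to_territory(accounts, my_segments, all_accounts=False):
    """Hypothetical helper: default to accounts in the user's own segments."""
    if all_accounts:  # the user asked for a broader, workspace-wide view
        return [a["name"] for a in accounts]
    mine = set(my_segments)
    # Keep accounts that share at least one segment with the user.
    return [a["name"] for a in accounts if mine & set(a["segments"])]


my_segments = ["west-enterprise"]
accounts = [
    {"name": "acme", "segments": ["west-enterprise", "customers"]},
    {"name": "globex", "segments": ["east-smb"]},
]
print(scope_to_territory(accounts, my_segments))
# ['acme']
```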

When company context is available, skills tailor recommendations to the user's product and ICP. See `references/my-company-context.md` for details.

## Customization

See `CONNECTORS.md` for details on the calendar connector and how tool references work.
