---
description: Generate a comprehensive strategic account plan
argument-hint: <company name or domain>
---

Generate a comprehensive account plan for "$ARGUMENTS".

## Process

1. **Full account research:** Follow the account-research skill to produce a complete account overview. Pull all available first-party (product), second-party (community), and third-party (intent) signals, along with CRM data, scores, and RoomieAI research.

2. **Stakeholder mapping:** Fetch the top 5 contacts at this company, sorted by member score in descending order. Classify each as Champion, Economic Buyer, Influencer, End User, or Unknown. Use Spark persona data when it is available; otherwise, infer the role from engagement patterns and activity recency. If a contact has neither Spark data nor activity data, classify them as Unknown.

3. **Engagement analysis:** Pull organization activity for the last 90 days, up to 50 activities. Identify trends: is engagement growing, stable, or declining? Which contacts are most active? Which channels are they using?

4. **Web search (supplementary):** Skip this step if the Common Room data is rich and the user has not asked for a search. If the data is thin or the user requests it, search for company news from the last 30 days: funding, acquisitions, product launches, leadership changes, and competitive moves.

5. **Synthesis:** Combine all data into a structured account plan. When the user's company context is available (see `references/my-company-context.md`), tailor the executive summary, opportunities, and action items to the user's product and ideal customer profile (ICP).
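
The fallback order in step 2 (Spark persona, then activity, then Unknown) can be sketched as below. This is a minimal sketch, not Common Room's API: the `Contact` fields, the function names, and the activity thresholds are hypothetical, and it assumes the Spark persona has already been mapped to one of the role labels.

```python
from dataclasses import dataclass
from typing import Optional

ROLES = {"Champion", "Economic Buyer", "Influencer", "End User"}


@dataclass
class Contact:
    # Hypothetical record; field names are assumptions, not a Common Room schema.
    name: str
    member_score: float
    spark_persona: Optional[str] = None  # assumed pre-mapped to a label in ROLES
    activity_count: int = 0
    days_since_last_activity: Optional[int] = None


def classify(contact: Contact) -> str:
    """Prefer Spark, fall back to activity, else return Unknown."""
    if contact.spark_persona in ROLES:
        return contact.spark_persona
    if contact.activity_count == 0 or contact.days_since_last_activity is None:
        return "Unknown"
    # Thresholds below (10 activities, 30 days, 3 activities) are assumptions.
    if contact.activity_count >= 10 and contact.days_since_last_activity <= 30:
        return "Champion"
    if contact.activity_count >= 3:
        return "Influencer"
    return "End User"


def map_stakeholders(contacts: list[Contact], limit: int = 5) -> dict[str, list[str]]:
    """Keep the highest-scoring contacts and group their names by role."""
    top = sorted(contacts, key=lambda c: c.member_score, reverse=True)[:limit]
    groups: dict[str, list[str]] = {}
    for contact in top:
        groups.setdefault(classify(contact), []).append(contact.name)
    return groups
```

The activity fallback in this sketch never returns Economic Buyer, on the assumption that activity volume alone says little about budget authority.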
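
One way to answer the three questions in step 3 is to split the 90-day window in half and compare activity counts. This is a sketch under stated assumptions: the `Activity` fields, the function name, the half-window comparison, and the 20% tolerance for "stable" are all hypothetical, and it assumes the 50-activity cap keeps the most recent records.

```python
from collections import Counter
from dataclasses import dataclass
from datetime import date


@dataclass
class Activity:
    # Hypothetical record; field names are assumptions, not a Common Room schema.
    contact: str
    channel: str
    occurred_on: date


def analyze_engagement(activities: list[Activity], today: date,
                       window_days: int = 90, cap: int = 50) -> dict:
    """Summarize trend, most active contacts, and top channels."""
    in_window = [a for a in activities
                 if 0 <= (today - a.occurred_on).days < window_days]
    # Assumption: the cap keeps the newest activities.
    sample = sorted(in_window, key=lambda a: a.occurred_on, reverse=True)[:cap]

    half = window_days // 2
    recent = sum(1 for a in sample if (today - a.occurred_on).days < half)
    earlier = len(sample) - recent

    # Assumption: a change within 20% of the earlier half counts as stable.
    if not sample:
        trend = "no data"
    elif recent > earlier * 1.2:
        trend = "growing"
    elif recent < earlier * 0.8:
        trend = "declining"
    else:
        trend = "stable"

    return {
        "trend": trend,
        "top_contacts": Counter(a.contact for a in sample).most_common(3),
        "top_channels": Counter(a.channel for a in sample).most_common(3),
        "capped": len(sample) >= cap,  # True when older activity may be missing
    }
```

When `capped` is true, the earlier half may be undercounted, which biases the result toward "growing". Treat the trend as tentative in that case and say so in the plan.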
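
The decision rule in step 4 can be sketched as a gate plus a 30-day filter. The process does not define "thin", so the cutoffs here (fewer than 3 contacts or fewer than 10 activities), the function names, and the `(headline, published)` tuple shape are assumptions for illustration.

```python
from datetime import date


def should_search(contact_count: int, activity_count: int, user_requested: bool) -> bool:
    """An explicit user request always triggers a search; otherwise only thin data does."""
    # Hypothetical definition of "thin"; adjust to the account.
    data_is_thin = contact_count < 3 or activity_count < 10
    return user_requested or data_is_thin


def recent_news(items: list[tuple[str, date]], today: date,
                max_age_days: int = 30) -> list[tuple[str, date]]:
    """Keep (headline, published) pairs from the last 30 days, newest first."""
    fresh = [item for item in items if 0 <= (today - item[1]).days <= max_age_days]
    return sorted(fresh, key=lambda item: item[1], reverse=True)
```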

## Output Format

```
## Account Plan: [Company Name]

### Executive Summary
[3-4 sentences: relationship status, key opportunity, primary risk, recommended priority]

### Account Overview
| Field | Value |
|-------|-------|
| Industry | ... |
| Size | ... |
| Domain | ... |
| CRM Owner | ... |
| Opp Stage | ... |
| ARR | ... |
| Scores | ... |

### Stakeholder Map

**Champions**
- [Name] — [Title] — [Key signals, last activity date]

**Economic Buyers**
- [Name] — [Title] — [Key signals]

**Influencers**
- [Name] — [Title] — [Key signals]

**End Users**
- [Name] — [Title] — [Key signals]

### Engagement Analysis
[Trend summary: growing/stable/declining, most active contacts, top channels, comparison to 90 days prior if data available]

### Recent News [Include only if web search was run]
[Web search findings with sources and dates]

### Opportunities
1. [Signal-backed opportunity with specific next step]
2. ...

### Risks
1. [Signal-backed risk with mitigation]
2. ...

### Prioritized Action Items
1. [Specific action] — [Owner suggestion] — [Timeline]
2. ...
3. ...
```

Ground every insight in actual data, and state explicitly when data is thin or unavailable.

**If Common Room returns sparse data for this account**, produce an abbreviated plan that covers only the sections backed by real data. Do not generate a full account plan from minimal input: a short, honest plan with clearly noted gaps is far more useful than a comprehensive-looking plan built on fabricated details. Omit any of the Stakeholder Map, Engagement Analysis, Opportunities, and Risks sections that have no data to support them.
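
The omission rule can be sketched as below: render a section only when it has supporting entries, and list the rest as gaps. The function name, the `evidence` mapping, and the "Data gaps" line are hypothetical; only the four section names come from the rule above.

```python
# Sections that are dropped when no data supports them.
OPTIONAL_SECTIONS = ["Stakeholder Map", "Engagement Analysis", "Opportunities", "Risks"]


def render_optional_sections(evidence: dict[str, list[str]]) -> str:
    """Render supported sections and name the omitted ones.

    `evidence` is a hypothetical mapping of section name to data-backed entries.
    """
    blocks: list[str] = []
    gaps: list[str] = []
    for section in OPTIONAL_SECTIONS:
        entries = evidence.get(section, [])
        if entries:
            bullets = "\n".join(f"- {entry}" for entry in entries)
            blocks.append(f"### {section}\n{bullets}")
        else:
            gaps.append(section)  # omit the section instead of inventing content
    if gaps:
        # The wording of this line is an assumption, not part of the template.
        blocks.append("Data gaps: " + ", ".join(gaps))
    return "\n\n".join(blocks)
```

Naming the omitted sections lets the reader tell "no data found" apart from "not checked".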
