---
description: Generate a weekly prep briefing from your calendar and Common Room
argument-hint: "[date range, defaults to next 7 days]"
---

Generate a weekly prep briefing using Common Room and your calendar.

Follow the weekly-prep-brief skill:
1. Use the ~~calendar connector to retrieve all external meetings scheduled for the next 7 days (or for the date range specified in "$ARGUMENTS"). Filter out internal meetings and keep only calls with customers, prospects, or partners.
2. If no ~~calendar connector is available, ask the user to list their external calls (company name, date, attendees).
3. For each external meeting, run account research on the company and contact research on the attendees in parallel.
4. Compile the results into a single weekly briefing: a week overview followed by per-meeting sections sorted by date.
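
The steps above can be sketched in Python to make the filtering, parallel research, and ordering concrete. This is a minimal sketch, not the skill's actual implementation. `Meeting`, `research_account`, `research_contact`, and the other names are hypothetical stand-ins for the connector output and the Common Room lookups. It also assumes that attendees are email addresses and that a meeting counts as external when at least one attendee is outside your company's domain.

```python
import asyncio
from dataclasses import dataclass
from datetime import date, timedelta


@dataclass
class Meeting:
    """Hypothetical meeting record; real calendar output may differ."""
    company: str
    day: date
    attendees: list[str]  # Assumption: attendees are email addresses.


def external_attendees(meeting: Meeting, internal_domain: str) -> list[str]:
    """Return attendees whose email domain differs from the internal one."""
    return [
        email for email in meeting.attendees
        if email.rpartition("@")[2].lower() != internal_domain.lower()
    ]


async def research_account(company: str) -> str:
    # Hypothetical stub standing in for the account research lookup.
    return f"Account notes for {company}"


async def research_contact(email: str) -> str:
    # Hypothetical stub standing in for the contact research lookup.
    return f"Contact notes for {email}"


async def prep_meeting(meeting: Meeting, internal_domain: str) -> str:
    """Step 3: run account and contact research concurrently."""
    guests = external_attendees(meeting, internal_domain)
    notes = await asyncio.gather(
        research_account(meeting.company),
        *(research_contact(email) for email in guests),
    )
    header = f"## {meeting.day.isoformat()}: {meeting.company}"
    return "\n".join([header, *(f"- {note}" for note in notes)])


async def weekly_brief(
    meetings: list[Meeting], start: date, internal_domain: str, days: int = 7
) -> str:
    # Step 1: keep external meetings in the window [start, start + days).
    end = start + timedelta(days=days)
    selected = sorted(
        (
            m for m in meetings
            if start <= m.day < end and external_attendees(m, internal_domain)
        ),
        key=lambda m: m.day,
    )
    # gather() returns results in argument order, so sections stay sorted by date.
    sections = await asyncio.gather(
        *(prep_meeting(m, internal_domain) for m in selected)
    )
    # Step 4: week overview first, then one section per meeting.
    overview = f"# Week overview\n{len(selected)} external meeting(s)"
    return "\n\n".join([overview, *sections])
```

The `meetings` list can come from either the ~~calendar connector (step 1) or the user's own list of calls (step 2). The domain check is only a heuristic: an outside attendee such as a vendor would also pass it, so use judgment to keep only customers, prospects, and partners.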

Keep each per-meeting section tight and scannable. The full briefing should be readable in under 10 minutes.
