# The `Me` Object: User Context Guide

## What `Me` Is

The `Me` object in Common Room represents the currently authenticated user. Fetching it at the start of a session gives the LLM the context it needs to personalize outputs and scope queries correctly.

Always fetch `Me` before running account research, prospecting, or any workflow that should be scoped to the user's territory.
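
One way to enforce this ordering is to fetch `Me` when the session is created and pass it into every workflow. A minimal sketch, using a hypothetical `fetch_me` callable that wraps the real Common Room lookup; the `Session` class and the stub are the example's own helpers:

```python
from typing import Any, Callable

Me = Any


class Session:
    """Hypothetical session wrapper that loads `Me` before any workflow runs."""

    def __init__(self, fetch_me: Callable[[], Me]) -> None:
        # Fetch once, at session start, so no workflow can run without it.
        self.me = fetch_me()

    def run(self, workflow: Callable[[Me], Any]) -> Any:
        # Every workflow receives the same cached user context.
        return workflow(self.me)


def stub_fetch_me() -> Me:
    # Stand-in for the real lookup; the returned value is a placeholder.
    return "example-me"


session = Session(stub_fetch_me)
result = session.run(lambda me: me)
```

Because the fetch happens in the constructor, a failed lookup stops the session before any unscoped query is issued.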

## What `Me` Returns

### User Profile
- Login identifier (email or username)
- Full name and display name
- Job title and role
- Persona in Common Room (e.g., AE, SDR, CSM, Manager)
- All linked profiles (e.g., Salesforce user ID, LinkedIn handle)

### User Segments ("My Segments")
- A list of all segments that belong to this user, each with its name and segment ID
- Corresponds to the **"My Segments" tab** in the Common Room product

## How to Use `Me` Context

### 1. Scope queries and respect territory boundaries
When running account research, prospecting, or generating briefings, filter results to the user's own segments unless the user asks for a broader view.

> Default: "Show me accounts showing buying signals" -> scope to My Segments
>
> Override: "Show me all accounts in the workspace showing buying signals" -> remove segment scope

If the user asks about an account that is not in their segments, say so before proceeding: "This account doesn't appear to be in your segments. Would you still like me to research it?"

### 2. Personalize outreach and briefings
Use the user's name, title, and role to personalize outputs. For example, reference their territory in a weekly brief or use their name in drafted emails.
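
A minimal sketch of both cases, assuming segment names are a reasonable label for the user's territory. The helper names, output wording, and sample values are hypothetical.

```python
def brief_heading(display_name: str, segment_names: list[str]) -> str:
    """Build a weekly brief heading that names the user and their territory."""
    heading = f"Weekly brief for {display_name}"
    # Assumption: segment names stand in for the user's territory.
    territory = ", ".join(segment_names)
    return f"{heading} ({territory})" if territory else heading


def email_signature(full_name: str, job_title: str) -> str:
    """Sign a drafted email with the user's full name and job title."""
    return f"{full_name}\n{job_title}"


# Placeholder values for illustration only.
print(brief_heading("Example", ["Territory A", "Territory B"]))  # Weekly brief for Example (Territory A, Territory B)
```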

### 3. Infer context for reasoning
The user's Persona in CR influences how outputs should be framed:
- **AE / AM / Account Executive / Account Manager** — focus on pipeline, deals, expansion, close timelines
- **SDR / BDR / Sales Development Representative / Business Development Representative** — focus on prospecting, warm signals, first-touch outreach
- **CSM / Customer Success Manager** — focus on health, retention, expansion, champion engagement
- **Manager / Director / VP** — focus on team-level trends, not individual outreach
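
The mapping above can be sketched as a lookup table. This assumes the persona arrives as a single string matching one of the listed labels; the `focus_for` helper and the `None` fallback for unlisted personas are assumptions.

```python
from typing import Optional

# Each group of persona labels shares one framing focus.
PERSONA_GROUPS = [
    (
        ("ae", "am", "account executive", "account manager"),
        "pipeline, deals, expansion, close timelines",
    ),
    (
        (
            "sdr",
            "bdr",
            "sales development representative",
            "business development representative",
        ),
        "prospecting, warm signals, first-touch outreach",
    ),
    (
        ("csm", "customer success manager"),
        "health, retention, expansion, champion engagement",
    ),
    (
        ("manager", "director", "vp"),
        "team-level trends, not individual outreach",
    ),
]

# Flatten the groups into a label -> focus dictionary.
FOCUS_BY_PERSONA = {
    label: focus for labels, focus in PERSONA_GROUPS for label in labels
}


def focus_for(persona: str) -> Optional[str]:
    """Hypothetical helper: return the framing focus, or None if unlisted."""
    # Normalize case and surrounding whitespace, then match the whole label.
    return FOCUS_BY_PERSONA.get(persona.strip().lower())
```

Matching the whole label rather than a substring matters here: "Account Manager" and "Customer Success Manager" both contain "Manager" but should not receive the team-level framing.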
