# My Company Context

## Purpose

Some skills produce better output when they understand the user's company: what it sells, its ideal customer profile (ICP), and its competitive positioning. This context lets the LLM tailor account research, call prep, and outreach to the user's specific product and value proposition.

## How to Gather Company Context

1. **Me object:** Fetch the `Me` object. It includes the user's company name and title.
2. **CR lookup:** Look up the user's company as an Organization in Common Room (CR) to get its firmographics, industry, and description.
3. **Web search:** If the CR data is sparse or looks stale, search the web for the company's customer case studies, product pages, and marketing materials. These supply current positioning context that CR firmographics alone don't capture.
4. **Session context:** Check whether the user has already described their product, ICP, or value proposition in the current conversation.
5. **Ask once:** If the steps above yield no company context, ask the user, at most once per session: "To tailor my recommendations, can you briefly describe what your company does and who your ideal customers are?"
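
The steps above can be sketched as a single fallback chain. This is a minimal sketch, not a Common Room API: the five callables (`fetch_me`, `lookup_org`, `looks_stale`, `search_web`, `ask_user`), the `Session` and `merge` helpers, and the dictionary keys are all hypothetical.

```python
from dataclasses import dataclass, field

ASK_PROMPT = (
    "To tailor my recommendations, can you briefly describe what your "
    "company does and who your ideal customers are?"
)
# In this sketch, any one of these hypothetical keys counts as usable context
POSITIONING_KEYS = ("description", "product", "icp", "value_prop", "user_answer")


@dataclass
class Session:
    """Hypothetical per-session state."""
    stated: dict = field(default_factory=dict)  # what the user already said
    asked: bool = False  # enforces "ask once per session"


def merge(context, extra):
    """Copy non-empty values so blanks never overwrite known data."""
    context.update({key: value for key, value in extra.items() if value})


def gather_company_context(session, fetch_me, lookup_org, looks_stale, search_web, ask_user):
    # All five callables are hypothetical stand-ins.
    # Step 1: company name and title from the Me object
    me = fetch_me()
    context = {"company": me["company"], "title": me["title"]}

    # Step 2: Organization lookup (may find nothing)
    org = dict(lookup_org(context["company"]) or {})
    merge(context, org)

    # Step 3: search the web only when the record is sparse or looks stale
    sparse = not (org.get("industry") and org.get("description"))
    if sparse or looks_stale(org):
        merge(context, search_web(context["company"]))

    # Step 4: add what the user already described in this session
    merge(context, session.stated)

    # Step 5: ask only if nothing usable was found and we have not asked yet
    has_context = any(context.get(key) for key in POSITIONING_KEYS)
    if not has_context and not session.asked:
        session.asked = True
        session.stated["user_answer"] = ask_user(ASK_PROMPT)
        merge(context, session.stated)
    return context


# Usage with made-up stubs: both lookups come back empty, so step 5 runs
demo = gather_company_context(
    Session(),
    fetch_me=lambda: {"company": "ExampleCo", "title": "AE"},
    lookup_org=lambda name: None,
    looks_stale=lambda org: False,
    search_web=lambda name: {},
    ask_user=lambda prompt: "We sell analytics to retailers.",
)
print(demo["user_answer"])  # We sell analytics to retailers.
```

Storing both the answer and the `asked` flag on the session lets later skills reuse the answer and avoids repeating the question if the user skips it.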

## How to Use It

- **Account research (reasoning step):** Position findings relative to the user's ICP (e.g., "This account fits your ICP because...").
- **Call prep (talking points):** Frame talking points around the value of the user's product, not generic advice.
- **Compose outreach (value bridge):** Ground the pitch in the user's specific product and positioning.
- **Prospecting:** Suggest ICP attributes as default filters when the user doesn't specify any criteria.
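
One way to apply these rules is to map each writing skill to a framing instruction and treat prospecting as a default-filter decision. This is a rough sketch: the skill keys, the template wording, the context fields (`icp`, `product`, `value_prop`, `icp_criteria`), and both function names are hypothetical.

```python
# Assumption: hypothetical skill keys and illustrative template wording
FRAMING = {
    "account_research": "Position findings relative to this ICP: {icp}.",
    "call_prep": "Frame talking points around this product value: {value_prop}.",
    "compose_outreach": "Ground the pitch in {product} and its positioning: {value_prop}.",
}


def framing_instruction(skill, context):
    """Return a tailored instruction, or None if a needed field is missing."""
    template = FRAMING[skill]  # raises KeyError for an unknown skill
    try:
        return template.format(**context)
    except KeyError:
        return None  # not enough company context to tailor this skill


def prospecting_filters(user_criteria, context):
    """Return (filters, is_suggestion); the user's own criteria always win."""
    if user_criteria:
        return dict(user_criteria), False
    # Fall back to ICP attributes (hypothetical `icp_criteria` field)
    return dict(context.get("icp_criteria", {})), True


# Usage with made-up context
context = {
    "icp": "mid-market retailers",
    "icp_criteria": {"industry": "Retail"},
}
print(framing_instruction("account_research", context))
# Position findings relative to this ICP: mid-market retailers.
print(prospecting_filters(None, context))
# ({'industry': 'Retail'}, True)
```

The `is_suggestion` flag lets the skill present ICP-derived filters as suggestions the user can accept or change, rather than applying them silently.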
