---
name: account-research
description: "Research a company using Common Room data, including companies not yet in your workspace. Triggers on 'research [company]', 'tell me about [domain]', 'pull up signals for [account]', 'what's going on with [company]', 'what's the tech stack at [domain]', 'who's on the buying committee at [company]', 'who are we missing at [company]', or any account-level question."
---

# Account Research

When a company isn't in Common Room, look it up in Prospector instead of stopping.

**Company context** means what the user's company sells and who it sells to (its ideal customer profile, or ICP). Load it only when a step uses it (fit, ICP or positioning), not for plain lookups. `Me.company` gives the company's name, domains and a summary. If that's empty, look the company up as an Organization, then search the web. If neither helps, ask the user, at most once per session.
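
A minimal sketch of that fallback order, assuming each source can be wrapped as a function that returns text or nothing. `CompanyContext`, `sources` and `ask_user` are hypothetical names, not part of Common Room.

```python
from typing import Callable, Optional

Source = Callable[[], Optional[str]]


class CompanyContext:
    """Hypothetical helper: loads lazily, and the first non-empty source wins."""

    def __init__(self, sources: list[Source], ask_user: Source) -> None:
        # Assumed order: Me.company, Organization lookup, web search.
        self._sources = sources
        self._ask_user = ask_user
        self._loaded = False
        self._value: Optional[str] = None

    def get(self) -> Optional[str]:
        if not self._loaded:
            # Mark as loaded even if nothing is found, so the user is asked at most once.
            self._loaded = True
            for source in [*self._sources, self._ask_user]:
                value = source()
                if value:
                    self._value = value
                    break
        return self._value
```

Nothing runs until `get()` is called, so a plain lookup never pays for the context.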

## Step 0: Load User Context (Me)

Fetch the `Me` object for the user's title, role, personas and segments. Default queries to the user's own segments ("My Segments") unless they ask for a broader view; the account lookup in Step 2 is the exception and searches the whole workspace.

## Step 1: Identify the Interaction Pattern

- **Pattern 1 — Full overview** ("Tell me about Datadog"): fetch the full property set and produce the briefing in Step 6.
- **Pattern 2 — Targeted question** ("Who owns the Snowflake account?"): fetch only the relevant properties and answer in 1–3 sentences, not a brief.
- **Pattern 3 — Sparse or missing data:** say what Common Room has. No record → Prospector (Step 3.5); limited data → web search (Step 4).
- **Pattern 4 — Combined reasoning** ("Is Stripe a good fit?"): fetch the data, then reason over it (Step 5).
- **Pattern 5 — Buying committee** ("Who are we missing at acme.io?"): Step 5.5.
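
One way to read these patterns, as a sketch: four depend on the question, while Pattern 3 depends on what the lookup returns. Treating Pattern 3 as a detour before the final step is an assumption, and the intent names and `route` helper are hypothetical.

```python
# Hypothetical intent names for Patterns 1, 2, 4 and 5.
FINAL_STEP = {
    "full_overview": "Step 6",
    "targeted": "short answer",
    "reasoning": "Step 5",
    "buying_committee": "Step 5.5",
}


def route(intent: str, has_record: bool, is_sparse: bool) -> list[str]:
    """Hypothetical helper: list the steps to take after the account lookup."""
    plan = []
    # Assumption: Pattern 3 adds a step instead of replacing the user's intent.
    if not has_record:
        plan.append("Step 3.5")  # no record: Prospector
    elif is_sparse:
        plan.append("Step 4")  # limited data: web search
    plan.append(FINAL_STEP[intent])
    return plan
```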

## Step 2: Look Up the Account

Find the Organization by domain (`companyWebsite`) or name (`companyName`) across the whole workspace, not just My Segments; if it isn't in My Segments, say so. Try an exact match first. If that returns nothing, try a partial match and confirm the result with the user before proceeding.

If there's still no match, the company isn't in the workspace. Go to Step 3.5 with its domain; if the user gave only a name, ask for the domain.
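
The lookup order can be sketched over an in-memory list that stands in for the workspace. `find_account`, its status strings and the case-insensitive matching are assumptions for illustration.

```python
from typing import Optional


def find_account(
    orgs: list[dict], domain: Optional[str] = None, name: Optional[str] = None
) -> tuple[str, list[dict]]:
    """Hypothetical helper: return the next action and any matching records."""
    if domain:
        field, query = "companyWebsite", domain.lower()
    elif name:
        field, query = "companyName", name.lower()
    else:
        raise ValueError("need a domain or a name")

    # Assumption: matching ignores case.
    exact = [o for o in orgs if o.get(field, "").lower() == query]
    if exact:
        return "found", exact

    partial = [o for o in orgs if query in o.get(field, "").lower()]
    if partial:
        return "confirm_with_user", partial

    # Prospector needs a domain, so ask for one when only a name was given.
    return ("prospector" if domain else "ask_for_domain"), []
```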

## Step 3: Fetch the Right Properties

Call `commonroom_get_catalog` for the Organization properties this workspace has, then `commonroom_list_objects` with only the `properties` the question needs:

- `leadScores`: `{scoreId, score, percentile}` per configured score. Report the raw score or percentile, never a label.
- `researchResults`: RoomieAI research answers, each with its `promptName`; `isPrimaryPrompt` marks the primary account summary.
- `topContacts`: up to 5 names and titles, with no scores; it can still list people who have left. Use it for a quick "who's there" and for the departure check below, not as the ranked contact list.
- `profiles`: linked CRM records.
- `cf_*`: CRM and other custom fields (owner, stage, ARR). Find their IDs with objectType `CustomField`.
- `about`, `employees`, `subIndustry`, `location`, `technologies`, `revenueRangeMin`, `revenueRangeMax`
- `recentNews`, `recentJobOpenings`, `surgingTopics`

**Contacts at the account:** make a second `commonroom_list_objects` call on Contact with `companyWebsite` `eq` the domain, limit 5–10, requesting `title`, `leadScores`, `jobChangeDate`, `previousCompany` and `recentActivities`. Sort descending by a contact lead score (`ls_*`) where the workspace has one, otherwise by `latest_activity`; check the LeadScore list to pick the score, since organization scores also appear there. Flag anyone whose `jobChangeDate` is recent as a new arrival. This query returns only current employees, so to find departures, fetch `currentCompany` for any `topContacts` entry it didn't return. Anyone now at another company has left; flag them, especially a former champion.

**Recent activity at the account** (full overview): call `commonroom_list_objects` on Activity with `organizationId`, sorted by `activityTime` descending, limit 15. `EmploymentStarted` entries show contacts taking new roles. When the previous role at this company has no `finishedAt`, the new role may be a side role rather than a departure, so say which the data shows.
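
A minimal sketch of the arrival and departure checks for contacts. It assumes contacts can be matched by name and that `jobChangeDate` is already parsed to a date; the caller sets the window for "recent". `flag_movers` and `fetch_current_company` are hypothetical names.

```python
from datetime import date, timedelta
from typing import Callable, Optional


def flag_movers(
    top_contacts: list[str],
    current: dict[str, dict],  # contact query results, keyed by name
    fetch_current_company: Callable[[str], Optional[str]],  # hypothetical lookup
    account: str,
    today: date,
    window_days: int,  # the caller's cutoff for "recent"
) -> tuple[list[str], list[tuple[str, str]]]:
    """Hypothetical helper: return (new arrivals, departures with their new company)."""
    cutoff = today - timedelta(days=window_days)
    arrivals = [
        name
        for name, c in current.items()
        if c.get("jobChangeDate") and c["jobChangeDate"] >= cutoff
    ]

    returned = set(current)
    departures = []
    for name in top_contacts:
        if name in returned:
            continue  # the contact query already shows them as current
        company = fetch_current_company(name)
        if company and company != account:
            departures.append((name, company))
    return arrivals, departures
```

Absence from the contact query doesn't prove a departure, because the query is capped at 5–10 rows. The sketch flags someone only when `currentCompany` names a different company.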

| User query type | Request |
|-----------------|---------|
| Full account overview | All of the above, plus the contact and activity queries |
| "Who owns this account?" | `profiles` and the owner `cf_*` field |
| "Is this company a good fit?" | `about`, `employees`, `subIndustry`, `technologies`, `leadScores` |
| "What signals is this account showing?" | `leadScores`, `researchResults`, `surgingTopics`, `recentNews`, `recentJobOpenings` |
| "Who are the top contacts?" | The contact query |
| "What does RoomieAI say about them?" | `researchResults` |
| "Find engineers at this account" | Contacts with `companyWebsite` `eq` the domain and a `title` filter; for people not in the workspace, `ProspectorContact` with `companyDomain` and `title` |
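
The property rows of this table can be sketched as a lookup that is then checked against the workspace catalog. The query-type keys and `select_properties` are hypothetical, and the catalog is assumed to be a set of property names.

```python
from typing import Optional

# Property lists follow the table; the keys are hypothetical shorthand.
REQUESTS = {
    "owner": ["profiles"],
    "fit": ["about", "employees", "subIndustry", "technologies", "leadScores"],
    "signals": [
        "leadScores",
        "researchResults",
        "surgingTopics",
        "recentNews",
        "recentJobOpenings",
    ],
    "research": ["researchResults"],
}


def select_properties(
    query_type: str, catalog: set[str], owner_field: Optional[str] = None
) -> tuple[list[str], list[str]]:
    """Hypothetical helper: split wanted properties into (available, missing)."""
    wanted = list(REQUESTS[query_type])
    if query_type == "owner" and owner_field:
        wanted.append(owner_field)  # the cf_* ID found via CustomField
    available = [p for p in wanted if p in catalog]
    missing = [p for p in wanted if p not in catalog]
    return available, missing
```

Request only the available list, and keep the missing list to tell the user what this workspace doesn't have.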

## Step 3.5: Look Up Companies Not in Common Room

When the company isn't in the workspace (Step 2), find it in Prospector: `ProspectorCompany` with `groupWebsite` `eq` the domain (exact match; `like` returns unrelated companies), requesting `description`, `employees`, `revenueRange`, `subIndustry`, `technologies` and `location`. Prospector holds only companies that aren't in your workspace. Reading it adds nothing to the workspace.

Label these fields as coming from Prospector and keep them separate from Common Room data. Prospector has no signals, scores or activity, so don't infer any.
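
A sketch of the labeling. The properties come from this step; the helper name is hypothetical.

```python
PROSPECTOR_FIELDS = [
    "description",
    "employees",
    "revenueRange",
    "subIndustry",
    "technologies",
    "location",
]


def label_prospector(record: dict) -> dict:
    """Hypothetical helper: keep non-empty requested fields, tagged with their source."""
    return {
        f"{name} (Prospector)": record[name]
        for name in PROSPECTOR_FIELDS
        if record.get(name) not in (None, "", [])
    }
```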

## Step 4: Web Search (Sparse Data Only)

Skip web search when Common Room returns rich data. When it's sparse (few properties, no activity, no scores), or the user asks for news or external context, search `"[company name]" news` for the last 30 days: funding, acquisitions, launches, executive changes.
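
A minimal sketch of that decision. It assumes "sparse" means all three conditions hold, and the caller sets the threshold for "few" properties; `web_search_plan` and its return keys are hypothetical.

```python
from datetime import date, timedelta
from typing import Optional


def web_search_plan(
    company: str,
    property_count: int,
    activity_count: int,
    score_count: int,
    user_wants_news: bool,
    today: date,
    min_properties: int,  # the caller's threshold for "few"
) -> Optional[dict]:
    """Hypothetical helper: return the search to run, or None to skip it."""
    # Assumption: data counts as sparse only when all three conditions hold.
    sparse = (
        property_count < min_properties and activity_count == 0 and score_count == 0
    )
    if not (sparse or user_wants_news):
        return None
    return {"query": f'"{company}" news', "since": today - timedelta(days=30)}
```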

## Step 5: Apply Reasoning (Pattern 4)

Compare the account's size, industry, tech stack and hiring to the ICP from the company context, and note timing signals (funding, trial status, an activity spike). Say which returned values each conclusion rests on.
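
One way to keep each conclusion tied to a returned value, as a sketch. The ICP criteria are made-up placeholders, `assess_fit` is a hypothetical helper, and `employees` is assumed to be a number.

```python
from typing import Any, Callable

Check = tuple[str, Callable[[Any], bool]]

# Placeholder ICP: real criteria come from the company context.
EXAMPLE_ICP: dict[str, Check] = {
    "size": ("employees", lambda n: 200 <= n <= 5000),
    "stack": ("technologies", lambda techs: "Snowflake" in techs),
    "hiring": ("recentJobOpenings", lambda jobs: len(jobs) > 0),
}


def assess_fit(account: dict, icp: dict[str, Check]) -> list[tuple[str, str, str]]:
    """Hypothetical helper: return (criterion, verdict, evidence) rows."""
    findings = []
    for criterion, (prop, matches) in icp.items():
        value = account.get(prop)
        if value is None:
            # Missing data is reported as unknown, never as a mismatch.
            findings.append((criterion, "unknown", f"{prop} not returned"))
        else:
            verdict = "match" if matches(value) else "mismatch"
            findings.append((criterion, verdict, f"{prop}={value!r}"))
    return findings
```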

## Step 5.5: Buying Committee (Pattern 5)

1. **List known contacts** at the account with `commonroom_list_objects` (contacts filtered by the organization): title, Spark persona, scores and recent activity.
2. **Map roles:** Champion, Economic Buyer, Technical Evaluator, End User or Gatekeeper. Use the Spark persona when present; otherwise infer from title and activity, and say it's inferred.
3. **Name the gaps** against the roles the deal needs, from the company context, or ask the user. Flag a champion who has left the company.
4. **Find candidates** for each gap among Prospector contacts at the account's domain, filtered by title and seniority. Show two or three per gap with title and why they fit.
5. **Save the chosen ones** once the user approves the names (see Saving below): call `commonroom_create_object` with `prospectorContactId`, and add them to a segment if asked. Then offer outreach (compose-outreach).

Output: a role map table (Role | Contact | Title | Engagement | Source of role) followed by Gaps and Candidates.
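
The role mapping and gap check (items 2 and 3) can be sketched as follows. The title hints, the `name`, `persona` and `left` keys and `map_roles` are hypothetical. Spark personas use the same five role names. Without a persona, the sketch infers from title only when the contact also has activity.

```python
# Hypothetical title keywords, checked in order.
TITLE_HINTS = [
    ("cfo", "Economic Buyer"),
    ("procurement", "Gatekeeper"),
    ("architect", "Technical Evaluator"),
    ("engineer", "End User"),
]


def map_roles(
    contacts: list[dict], needed: list[str]
) -> tuple[list[tuple[str, str, str]], list[str], list[str]]:
    """Hypothetical helper: return (role rows, gaps, departed champions)."""
    rows, departed = [], []
    for contact in contacts:
        # Spark personas use the same five role names.
        role, source = contact.get("persona"), "Spark persona"
        if not role and contact.get("recentActivities"):
            title = contact["title"].lower()
            role = next((r for hint, r in TITLE_HINTS if hint in title), None)
            source = "inferred"
        if contact.get("left"):
            # Someone who has left does not cover a role.
            if role == "Champion":
                departed.append(contact["name"])
        elif role:
            rows.append((role, contact["name"], source))

    covered = {role for role, _, _ in rows}
    gaps = [role for role in needed if role not in covered]
    return rows, gaps, departed
```

A departed champion shows up twice: once as a flag and once as a gap to fill from Prospector.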

## Step 6: Produce Output

Every fact must come from a tool call. Include a section only when Common Room returned data for it; omit the rest.

```
## [Company Name] — Account Overview

**Snapshot**
[2–3 sentences: what they do, plan/stage, relationship status]

**Key Details**
[Employee count, industry, location, domain, revenue]

**CRM & Ownership** [If CRM fields returned]
[Owner, opp stage, ARR]

**Scores** [If scores returned]
[All available scores as raw values or percentiles]

**Signal Highlights** [If activity/signals exist]
[3–5 most important signals with dates]

**Top Contacts** [If contacts returned]
[Name | Title | Score | Latest activity — top 5 from the contact query; flag new arrivals and anyone who left]

**RoomieAI Research** [If `researchResults` returned]
[Primary summary; names of the other research topics]

**Recommended Next Steps**
[2–3 specific, signal-backed actions]
```
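
A minimal sketch of the omit-when-empty rule, assuming each section's text has already been written from tool results. `render_sections` is a hypothetical helper; the section names come from the template.

```python
SECTIONS = [
    "Snapshot",
    "Key Details",
    "CRM & Ownership",
    "Scores",
    "Signal Highlights",
    "Top Contacts",
    "RoomieAI Research",
    "Recommended Next Steps",
]


def render_sections(content: dict[str, str]) -> tuple[str, list[str]]:
    """Hypothetical helper: return the briefing body and the omitted section names."""
    blocks, omitted = [], []
    for title in SECTIONS:  # template order
        text = content.get(title, "").strip()
        if text:
            blocks.append(f"**{title}**\n{text}")
        else:
            omitted.append(title)  # no placeholder text is emitted
    return "\n\n".join(blocks), omitted
```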

**Sparse or missing data:** show only what was returned and list what's missing (or say "Not in your workspace"); don't fill the template. Add Prospector fields and web findings under their own labels. If the company isn't in Common Room, ask "Want me to save [Company] to Common Room?" If the user agrees, create the organization with `commonroom_create_object`, passing `prospectorCompanyId` when Prospector found it and the domain otherwise.

**Saving:** ask before every write and show what will be written: the records, the fields and values, and any segment. Contacts and organizations upsert, so saving one that already exists updates it. Before creating a segment, look for an existing one with `commonroom_list_objects`. Report what was saved and anything rejected, with the reason.
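
A sketch of that write flow, with the tool calls passed in as stand-ins. `confirm`, `segment_exists`, `create_segment` and `upsert` are hypothetical, and `upsert` is assumed to return a rejection reason, or `None` on success.

```python
from typing import Callable, Optional


def save_records(
    records: list[dict],
    segment: Optional[str],
    confirm: Callable[[dict], bool],  # hypothetical: shows the preview, asks the user
    segment_exists: Callable[[str], bool],  # hypothetical segment lookup
    create_segment: Callable[[str], None],  # hypothetical segment write
    upsert: Callable[[dict, Optional[str]], Optional[str]],  # hypothetical record write
) -> dict:
    """Hypothetical helper: preview, confirm, write, then report the outcome."""
    report = {"saved": [], "rejected": []}
    if not confirm({"records": records, "segment": segment}):
        return report  # nothing is written without approval

    if segment and not segment_exists(segment):
        create_segment(segment)

    for record in records:
        reason = upsert(record, segment)  # assumption: None means success
        if reason is None:
            report["saved"].append(record)
        else:
            report["rejected"].append((record, reason))
    return report
```

The confirmation comes before the segment step because creating a segment is also a write.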

## Reference Files

- **`references/signals-guide.md`** — signal type taxonomy and interpretation guide
