# Common Room Signal Types — Interpretation Guide

## Signal Categories

### Product Signals (1st-Party)

| Signal | What it means |
|--------|--------------|
| Active seats increasing | Expansion within the account; outreach opportunity |
| Feature adoption (new features used) | Product engagement is deepening; good opening for an expansion conversation |
| Login frequency spike | Increased engagement; follow up to understand why |
| Login frequency drop | Risk of disengagement or churn; reach out proactively |
| Trial started | Active evaluation; time-sensitive, so prioritize |
| Trial nearing expiry | Decision point approaching; act immediately |
| Support tickets opened | Potential friction; check for recurring patterns across tickets |
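
"Spike" and "drop" only mean something relative to an account's normal activity. One way to make them concrete is the minimal sketch below, which compares the latest week of logins with the average of earlier weeks. The function name `login_trend`, the weekly granularity, and the 50% threshold are illustrative assumptions, not Common Room definitions.

```python
def login_trend(weekly_logins: list[int], threshold: float = 0.5) -> str:
    """Hypothetical helper: label the latest week relative to earlier weeks.

    weekly_logins is ordered oldest to newest.
    threshold=0.5 (a 50% change) is an assumed cutoff; tune it per product.
    """
    if len(weekly_logins) < 2:
        return "insufficient data"

    *history, latest = weekly_logins
    baseline = sum(history) / len(history)

    # With no prior logins, any activity counts as a spike.
    if baseline == 0:
        return "spike" if latest > 0 else "stable"

    # Relative change against the account's own baseline.
    change = (latest - baseline) / baseline
    if change >= threshold:
        return "spike"
    if change <= -threshold:
        return "drop"
    return "stable"


print(login_trend([40, 42, 38, 70]))  # spike (baseline 40, +75%)
print(login_trend([40, 42, 38, 15]))  # drop (baseline 40, -62.5%)
```

Using each account's own baseline keeps large and small accounts comparable, though very small counts will swing past a percentage threshold easily.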

### Community Signals (2nd-Party)

| Signal | What it means |
|--------|--------------|
| New community post | Actively engaged; has a question or idea |
| Reply / reaction to post | Participating in the community |
| Forum thread started | Seeking help or sharing feedback; opportunity to engage directly |
| Documentation viewed (specific page) | Researching a specific feature; high value if tied to an expansion area |
| Event registration/attendance | Strong engagement and intent signal |

### Intent Signals (3rd-Party)

| Signal | What it means |
|--------|--------------|
| Hiring for relevant roles | Growing team, budget exists |
| Funding announced | New budget likely available — reach out congratulating |
| Company news / press mention | Good hook for outreach |
| Tech stack change | May need new integrations |
| Competitive product removed from stack | Window of opportunity — very high priority |
| Website activity spike | Active research phase |
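
Removing a competitor's product is a special case of a tech stack change, so both signals can be derived by comparing two snapshots of the stack. A minimal sketch, assuming each snapshot is available as a set of product names; the function `stack_signals`, the "normal" priority label, and all product names are hypothetical.

```python
def stack_signals(
    previous: set[str], current: set[str], competitors: set[str]
) -> list[tuple[str, str]]:
    """Hypothetical helper: return (priority, description) pairs."""
    removed = previous - current
    added = current - previous
    competitor_removed = removed & competitors

    # Competitor removals come first: they are the very-high-priority case.
    signals = [
        ("very high", f"competitor removed: {p}")
        for p in sorted(competitor_removed)
    ]
    # Every other addition or removal is a generic stack change
    # ("normal" is an assumed label).
    signals += [("normal", f"added: {p}") for p in sorted(added)]
    signals += [
        ("normal", f"removed: {p}") for p in sorted(removed - competitor_removed)
    ]
    return signals


# Hypothetical product names.
print(stack_signals({"RivalCo", "ToolA"}, {"ToolA", "ToolB"}, {"RivalCo"}))
# [('very high', 'competitor removed: RivalCo'), ('normal', 'added: ToolB')]
```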

### Relationship Signals

| Signal | What it means |
|--------|--------------|
| Recent meeting logged | Active relationship — context available |
| No meeting in 90+ days | Relationship cooling — check in |
| Open opportunity in CRM | Active deal — coordinate with AE |
| Champion job change | Relationship risk or opportunity |
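
The two meeting signals reduce to a date comparison. In this minimal sketch the 90-day cutoff comes from the table, while the 30-day window for "recent", the "neutral" label, and the function name `relationship_status` are assumptions.

```python
from datetime import date
from typing import Optional

COOLING_DAYS = 90  # from the table: no meeting in 90+ days
RECENT_DAYS = 30   # assumption: what counts as a "recent" meeting


def relationship_status(last_meeting: Optional[date], today: date) -> str:
    """Hypothetical helper: classify a relationship by its last meeting date."""
    if last_meeting is None:
        return "no meeting on record"

    days_since = (today - last_meeting).days
    if days_since >= COOLING_DAYS:
        return "cooling"
    if days_since <= RECENT_DAYS:
        return "active"
    return "neutral"  # between the two windows


today = date(2025, 6, 30)
print(relationship_status(date(2025, 6, 20), today))  # active (10 days)
print(relationship_status(date(2025, 4, 1), today))   # cooling (90 days)
```

A missing date is kept separate from "cooling" because it may only mean that meetings were never logged.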

## Signal Interpretation Principles

1. **Recency matters most.** A signal from yesterday far outweighs one from 6 months ago. Always note timestamps.
2. **Signal clusters > single signals.** Multiple signals in the same direction are much stronger than any individual one.
3. **Absence of signals is a signal.** Minimal usage + no community engagement at a paid account = risk indicator.
4. **Contextualize against account stage.** Trial: conversion signals dominate. Mature customer: expansion and churn-risk signals dominate. Prospect: intent signals are paramount.
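
The four principles above can be combined into a rough per-theme score. This is a minimal sketch, not Common Room's scoring model: the exponential decay, the `Signal` type, the theme names, and every numeric constant are assumptions chosen for illustration. It also simplifies "minimal usage" to "no recent positive product or community signal".

```python
from collections import defaultdict
from dataclasses import dataclass

# All constants below are illustrative assumptions.
HALF_LIFE_DAYS = 30   # a signal loses half its weight every 30 days
CLUSTER_BONUS = 0.25  # extra multiplier per additional signal in a theme
QUIET_DAYS = 30       # window used to decide an account has gone quiet
STAGE_BOOST = 2.0     # multiplier for themes that dominate at a stage
STAGE_FOCUS = {
    "trial": {"conversion"},
    "mature": {"expansion", "churn_risk"},
    "prospect": {"intent"},
}


@dataclass(frozen=True)
class Signal:
    """Hypothetical signal record."""
    category: str  # product, community, intent, or relationship
    theme: str     # direction it points, e.g. expansion or churn_risk
    age_days: int


def score_account(
    signals: list[Signal], stage: str, is_paid: bool
) -> dict[str, float]:
    weights: dict[str, list[float]] = defaultdict(list)

    # 1. Recency: exponential decay by age.
    for s in signals:
        weights[s.theme].append(0.5 ** (s.age_days / HALF_LIFE_DAYS))

    # 3. Absence: a quiet paid account gets one full-weight risk signal.
    engaged = any(
        s.category in ("product", "community")
        and s.theme != "churn_risk"
        and s.age_days <= QUIET_DAYS
        for s in signals
    )
    if is_paid and not engaged:
        weights["churn_risk"].append(1.0)

    scores = {}
    for theme, w in weights.items():
        # 2. Clusters: same-direction signals score above their plain sum.
        score = sum(w) * (1 + CLUSTER_BONUS * (len(w) - 1))
        # 4. Stage: boost the themes that dominate at this stage.
        if theme in STAGE_FOCUS[stage]:
            score *= STAGE_BOOST
        scores[theme] = score
    return scores


cluster = [Signal("product", "expansion", 0), Signal("community", "expansion", 30)]
print(score_account(cluster, "mature", is_paid=True))  # {'expansion': 3.75}
print(score_account([], "mature", is_paid=True))       # {'churn_risk': 2.0}
```

With a 30-day half-life, a signal from 180 days ago keeps 1/64 of its weight, so yesterday's signal counts roughly 60 times as much. Scores are kept per theme so that expansion and churn-risk evidence do not cancel each other out.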
