---
name: call-prep
description: "Prepare for a customer or prospect call using Common Room signals, and log what came out of it afterwards. Triggers on 'prep me for my call with [company]', 'prepare for a meeting with [company]', 'what should I know before talking to [company]', 'log my call with [company]', 'what came out of my call with [company]', 'update Common Room after my meeting', or any call preparation or follow-up request."
---

# Call Prep

**Company context** means what the user's company sells and who it sells to (its ICP). Load it only when a step uses it (fit, ICP or positioning), not for plain lookups. `Me.company` gives the company's name, domains and a summary; if that's empty, look the company up as an Organization, then search the web; if neither helps, ask the user once per session.
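
A minimal sketch of that fallback order. The function name, the `session` dict and the callables are hypothetical stand-ins for the real lookups, and caching the answer for the session is an assumption.

```python
from typing import Callable, Optional

Lookup = Callable[[], Optional[str]]


def load_company_context(
    sources: list[Lookup], ask_user: Lookup, session: dict
) -> Optional[str]:
    """Return context from the first source that has any (hypothetical helper).

    `sources` is expected in order: Me.company, Organization lookup, web search.
    """
    # Assumption: a found answer is cached so later steps skip the lookups.
    if session.get("company_context"):
        return session["company_context"]

    for source in sources:
        context = source()
        if context:
            session["company_context"] = context
            return context

    # Last resort: ask the user, but never more than once per session.
    if session.get("asked_user"):
        return None
    session["asked_user"] = True
    context = ask_user()
    if context:
        session["company_context"] = context
    return context or None
```

Passing callables rather than values keeps the later lookups from running when an earlier one already answered.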

## Prep Process

### Step 1: Identify the Account and Attendees

The company name is required; attendee names are optional.

**Calendar lookup:** If a `~~calendar` connector is available, search for upcoming meetings with the named company to automatically surface attendee names, meeting time, and any meeting notes or agenda. Use this to fill gaps the user didn't provide.

If neither attendees nor a calendar match can be found, ask: "Who will be on the call from [Company]? I can research each attendee to make your prep more useful."
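
One way to combine the user's input with the calendar, as a sketch. The `Meeting` shape and `resolve_attendees` are hypothetical, not the connector's real format. Matching on the exact company name and picking the earliest meeting are assumptions.

```python
from dataclasses import dataclass, field
from datetime import datetime
from typing import Optional


@dataclass
class Meeting:
    """Hypothetical shape for a calendar result."""
    company: str
    start: datetime
    attendees: list[str] = field(default_factory=list)


def resolve_attendees(
    company: str, given: list[str], upcoming: list[Meeting]
) -> tuple[list[str], Optional[Meeting], Optional[str]]:
    """Return (attendees, matched meeting, question to ask or None)."""
    if not company:
        raise ValueError("company name is required")

    # Assumption: case-insensitive exact match, earliest meeting first.
    matches = sorted(
        (m for m in upcoming if m.company.casefold() == company.casefold()),
        key=lambda m: m.start,
    )
    meeting = matches[0] if matches else None

    # Names from the user win; the calendar only fills the gap.
    attendees = list(given) or (list(meeting.attendees) if meeting else [])

    # Ask when neither attendees nor a calendar match can be found.
    question = None
    if not attendees and meeting is None:
        question = (
            f"Who will be on the call from {company}? "
            "I can research each attendee to make your prep more useful."
        )
    return attendees, meeting, question
```

With no calendar connector, pass an empty list for `upcoming`.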

### Step 2: Run Account Research

Follow the account-research skill. For call prep, prioritize recent product signals, open opportunities or the renewal timeline, risk signals (declining usage, support tickets, churned seats) and key recent events (funding, executive changes, new hires).

In the activity history, prioritize Gong and call recording activities; they show what was said in earlier conversations. Do not filter out call recordings by activity origin.
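
Prioritizing here can be read as reordering rather than filtering. In this sketch the `kind` and `occurred` keys and the labels in `CALL_KINDS` are hypothetical, and newest-first order within each group is an assumption.

```python
# Hypothetical labels; substitute whatever the activity data actually uses.
CALL_KINDS = {"gong_call", "call_recording"}


def prioritize_activities(activities: list[dict]) -> list[dict]:
    """Put call recordings first without dropping any activity."""
    # Assumption: newest first inside each group.
    newest_first = sorted(activities, key=lambda a: a["occurred"], reverse=True)
    # sorted() is stable and False sorts before True, so calls lead and the
    # date order is preserved. Activity origin is never inspected.
    return sorted(newest_first, key=lambda a: a["kind"] not in CALL_KINDS)
```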

### Step 3: Run Contact Research for Each Attendee

Follow the contact-research skill for each external attendee. Focus on their role and influence in the buying process, their own activity, recent signals of their current priorities, and their Spark persona if available.

### Step 4: Synthesize Talking Points and Objectives

From the account and contact research, work out:

- The **call objective** (discovery, demo, expansion, renewal, QBR)
- **3–5 talking points**, each grounded in a specific signal and, with company context, tied to the user's product
- **2–3 likely objections or topics** the customer may raise
- A **recommended outcome** for the call
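
These requirements can be sketched as a check on a draft. The dict keys and `check_prep` are hypothetical; only the objectives and the counts come from the list above.

```python
OBJECTIVES = {"discovery", "demo", "expansion", "renewal", "qbr"}


def check_prep(prep: dict) -> list[str]:
    """Return the problems found in a draft (hypothetical keys)."""
    problems = []
    if prep.get("objective", "").casefold() not in OBJECTIVES:
        problems.append("objective missing or unrecognized")

    points = prep.get("talking_points", [])
    if not 3 <= len(points) <= 5:
        problems.append("need 3-5 talking points")
    # Every talking point must name the signal it is grounded in.
    problems += [
        f"no signal for: {p['text']}" for p in points if not p.get("signal")
    ]

    if not 2 <= len(prep.get("objections", [])) <= 3:
        problems.append("need 2-3 objections or topics")
    if not prep.get("outcome"):
        problems.append("recommended outcome missing")
    return problems
```

A short count is a gap to report, not a reason to invent points.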

### Step 5: Recency Check (Web Search)

After the Common Room research, check for anything newer than its data. Common Room drives the prep; web search only adds recency.

- **Company news:** search `"[company name]" news` over the last 14 days for funding, launches, leadership changes, layoffs and partnerships.
- **Attendees:** search `"[full name]" "[company name]"` for recent articles, posts, talks or podcasts.

Put a significant item (a new round, a major hire) in Signal Highlights; mention the rest briefly.
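
A small sketch of the two query shapes and the 14-day window for company news. The function names are hypothetical, and treating both ends of the window as inclusive is an assumption.

```python
from datetime import date, timedelta


def build_queries(company: str, attendees: list[str]) -> list[str]:
    """One company news query, then one query per attendee."""
    return [f'"{company}" news'] + [f'"{name}" "{company}"' for name in attendees]


def is_recent(published: date, today: date, days: int = 14) -> bool:
    """True if `published` falls in the last `days` days (assumed inclusive)."""
    return today - timedelta(days=days) <= published <= today
```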

### Step 6: After the Call

Run this step when the seller asks to log the call or asks what came out of it. Write nothing without the seller's approval.

1. **Get the source.** Use the first of these that is available: the transcript or call analysis from `~~conversation intelligence` (Zoom, Gong) if connected; call recording activity in Common Room; the seller's notes. If none exists, ask for notes. Never infer what happened from the calendar entry alone.
2. **Match attendees.** Look up each external attendee by email with `commonroom_list_objects`. Offer to save anyone not found with `commonroom_create_object`. External attendees only; never log activities on teammates.
3. **Pull out what happened,** with a quote or timestamp for each: meeting type, each attendee's role (only when the source shows it), product feedback and feature requests, objections, commitments with owners and dates, and the next meeting if one was booked.
4. **Propose updates, grouped by record:**
   - An activity per attendee with `commonroom_create_object`. Body: one or two sentences from the source; `occurredAt`: the meeting time. Activity types:
     - demo → `UserInputAttendedDemoAdded`
     - other meeting → `UserInputAttendedMeetingAdded`
     - next meeting booked → `UserInputBookedMeetingAdded`
     - product feedback → `UserInputProvidedProductFeedbackAdded`
     - feature request → `UserInputSubmittedFeatureRequestAdded`
   - One note on the organization: summary, objections, next steps with owners and dates.
   - Role tags such as "Champion": look up existing tags with `commonroom_list_objects` (`objectType` Tag) and reuse them; create a missing one with `commonroom_create_object` (`objectType` Tag, `entityType` contact); apply them with `commonroom_update_object`.
5. **Write what's approved,** one approval per group, and report what was written and anything rejected, with the reason. Then offer a follow-up email (compose-outreach) or adding attendees to a segment.
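
The propose-then-write flow can be sketched as follows. The activity type names and `occurredAt` come from the steps above; every function name and other key is hypothetical and is not the tools' real payload. Spotting teammates by email domain and matching tags case-insensitively are assumptions.

```python
from typing import Callable, Optional

# Left-hand labels are hypothetical; right-hand names are from step 4.
ACTIVITY_TYPES = {
    "demo": "UserInputAttendedDemoAdded",
    "meeting": "UserInputAttendedMeetingAdded",
    "booked": "UserInputBookedMeetingAdded",
    "feedback": "UserInputProvidedProductFeedbackAdded",
    "feature_request": "UserInputSubmittedFeatureRequestAdded",
}


def propose_activities(
    findings: list[dict], meeting_time: str, own_domains: set[str]
) -> list[dict]:
    """Turn findings into proposed activities for external attendees only."""
    proposals = []
    for f in findings:
        # Assumption: a teammate has an email on one of the (lowercase) own domains.
        if f["email"].rsplit("@", 1)[-1].casefold() in own_domains:
            continue
        # Skip anything without a quote or timestamp behind it.
        if not f.get("source"):
            continue
        proposals.append({
            "attendee": f["email"],
            "type": ACTIVITY_TYPES[f["kind"]],
            "body": f["body"],
            "occurredAt": meeting_time,
            "source": f["source"],
        })
    return proposals


def plan_tags(wanted: list[str], existing: list[str]) -> tuple[list[str], list[str]]:
    """Split tags into (reuse, create). Assumes case-insensitive matching."""
    known = {t.casefold(): t for t in existing}
    reuse = [known[w.casefold()] for w in wanted if w.casefold() in known]
    create = [w for w in wanted if w.casefold() not in known]
    return reuse, create


def write_approved(
    groups: dict[str, list],
    approve: Callable[[str, list], bool],
    write: Callable[[object], Optional[str]],
) -> tuple[list, list]:
    """Ask once per group; return (written, rejected with reasons)."""
    written, rejected = [], []
    for name, items in groups.items():
        if not approve(name, items):
            rejected += [(item, "not approved") for item in items]
            continue
        for item in items:
            error = write(item)  # Hypothetical: None on success, else a reason.
            if error:
                rejected.append((item, error))
            else:
                written.append(item)
    return written, rejected
```

Keeping proposal and write in separate functions means `write` is only reachable through an approval.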

## Output Format

Include only sections you have real data for. Never invent deal context: no proposals, competitor comparisons, pricing, trial terms or objections that a tool call didn't return.

```
## Call Prep: [Company] — [Date/Time if known]

**Meeting Context**
[Attendees, meeting type, and any known agenda]

---

### Company Snapshot
[4–6 bullets: key account status, signals, and recent activity]

---

### Attendee Profiles

**[Attendee Name] — [Title]**
[3–4 bullets: role, recent activity, Spark persona if available, personal hook]

[Repeat for each attendee]

---

### Signal Highlights
[Top 3 signals most relevant to this specific call]

---

### Talking Points
1. [Point tied to a specific signal]
2. [Point tied to a specific signal]
3. [Point tied to a specific signal]

### Likely Topics / Objections to Prepare For
- [Topic or objection + suggested response]
- [Topic or objection + suggested response]

### Recommended Call Outcome
[1–2 sentences: what success looks like for this meeting]
```

**Sparse data** (few properties returned, no activity, null `sparkSummary`): show only what was returned plus any web findings, list what's missing, and say what you can look up next. Don't pad the template to fill empty sections.
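
A minimal sketch of that rule: render the sections that have data and name the rest. `render_prep`, the bullet-only layout and the "Missing:" line are assumptions that simplify the template above.

```python
def render_prep(title: str, sections: dict[str, list[str]]) -> str:
    """Render non-empty sections and list the empty ones (hypothetical helper)."""
    lines = [f"## {title}"]
    missing = []
    for heading, items in sections.items():
        if items:
            # Assumption: every section is rendered as a bullet list.
            lines += ["", f"### {heading}"] + [f"- {item}" for item in items]
        else:
            missing.append(heading)
    if missing:
        lines += ["", "Missing: " + ", ".join(missing)]
    return "\n".join(lines)
```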

**After the call (Step 6):**

```
## [Company] — [Meeting type], [date]

**Activities**
| Attendee | Activity type | Body | Source |
|---|---|---|---|

**Account note**
[Summary · Objections · Next steps with owners and dates]

**Tags**
| Attendee | Tag | Evidence |
|---|---|---|
```
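
Quotes from a transcript can contain pipes or line breaks, which would break these tables. A sketch of a safe row builder, assuming GitHub Flavored Markdown rendering; the `table` helper is hypothetical.

```python
def table(headers: list[str], rows: list[list[str]]) -> str:
    """Build a Markdown table (assumes GFM, where an escaped pipe is literal)."""

    def line(cells: list[str]) -> str:
        # Escape pipes and flatten newlines so each row stays on one line.
        safe = [str(c).replace("|", "\\|").replace("\n", " ") for c in cells]
        return "| " + " | ".join(safe) + " |"

    divider = "|" + "---|" * len(headers)
    return "\n".join([line(headers), divider] + [line(row) for row in rows])
```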

## Reference Files

- **`references/call-types-guide.md`** — guidance for different call types (discovery, expansion, renewal, QBR) and how to tailor prep accordingly
