# Call Types — Prep Guide

## Identifying the Call Type

If the user doesn't specify, infer from context:

- Trial + early signals = Discovery/Demo
- Active CRM opportunity = Demo/Evaluation/Negotiation
- Existing customer + renewal date = Renewal/QBR
- Expansion signals = Expansion
- Support tickets + declining usage = Save call
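
These rules can be sketched as a small lookup. This is a minimal sketch, assuming the account's signals have already been reduced to booleans; `AccountContext`, its fields, and `infer_call_types` are hypothetical names, not a Common Room or CRM schema.

```python
from dataclasses import dataclass


@dataclass
class AccountContext:
    """Hypothetical flags summarizing account signals (assumed, not a real schema)."""
    in_trial: bool = False
    early_signals: bool = False
    active_opportunity: bool = False
    is_customer: bool = False
    has_renewal_date: bool = False
    expansion_signals: bool = False
    support_tickets: bool = False
    usage_declining: bool = False


def infer_call_types(ctx: AccountContext) -> list[str]:
    """Return every call type whose rule matches, in rule order, without duplicates."""
    rules = [
        (ctx.in_trial and ctx.early_signals, ["Discovery", "Demo"]),
        (ctx.active_opportunity, ["Demo", "Evaluation", "Negotiation"]),
        (ctx.is_customer and ctx.has_renewal_date, ["Renewal", "QBR"]),
        (ctx.expansion_signals, ["Expansion"]),
        (ctx.support_tickets and ctx.usage_declining, ["Save"]),
    ]
    # dict.fromkeys drops repeats (e.g. "Demo") while preserving order.
    return list(dict.fromkeys(t for matched, types in rules if matched for t in types))


# Illustrative account: a customer with a renewal date, tickets, and falling usage.
at_risk = AccountContext(is_customer=True, has_renewal_date=True,
                         support_tickets=True, usage_declining=True)
print(infer_call_types(at_risk))  # ['Renewal', 'QBR', 'Save']
```

The sketch returns all candidates because several rules can match at once and the rules set no priority. An empty or multi-item result is a reasonable cue to confirm the call type with the user.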

---

## Discovery Call

**Goal:** Understand the prospect's pain, context, and fit.

- Identify which signals triggered the meeting and prepare open-ended questions tied to each one
- Form a hypothesis about the prospect's primary use case from their Spark persona and activity data
- **Talking point structure:** Signal -> question -> how you might help
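
One way to keep each talking point complete is to store its three parts together. In this minimal sketch, `TalkingPoint` and its fields are hypothetical names, and the sample text is invented for illustration.

```python
from dataclasses import dataclass


@dataclass(frozen=True)
class TalkingPoint:
    """Hypothetical container for the signal -> question -> help structure."""
    signal: str       # what the prospect did
    question: str     # open-ended question tied to that signal
    how_to_help: str  # how you might help, stated as a hypothesis

    def render(self) -> str:
        """Join the three parts in the order they come up on the call."""
        return " -> ".join([self.signal, self.question, self.how_to_help])


# Illustrative content only; not real account data.
point = TalkingPoint(
    signal="Viewed integration docs",
    question="What are you trying to connect?",
    how_to_help="Walk through a matching setup",
)
print(point.render())
```

All three fields are required, so a signal cannot be recorded without a question attached to it.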

## Demo Call

**Goal:** Show the product in the context of the prospect's specific needs.

- Note which features they've already explored and which competitors are in their stack
- Identify the audience (technical evaluator vs. economic buyer) and match the demo's depth to it
- Highlight 1-2 features chosen from their known activity

## Expansion Conversation

**Goal:** Identify and close an upsell, cross-sell, or seat expansion.

- Identify the product areas with the highest recent adoption, plus any emerging teams or use cases
- Lead with usage data that demonstrates the value already delivered
- Present expansion as a natural next step tied to their business outcomes
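
Finding high-adoption areas and emerging teams can be sketched as a comparison of two periods. This sketch assumes "highest recent adoption" means the largest gain in active users and "emerging" means active now but not before; both readings, the function names, and the sample numbers are assumptions.

```python
def top_growing_areas(previous: dict[str, int], current: dict[str, int],
                      top_n: int = 2) -> list[str]:
    """Hypothetical helper: areas with the largest gain in active users (assumed metric)."""
    gains = {area: users - previous.get(area, 0) for area, users in current.items()}
    growing = [area for area, gain in gains.items() if gain > 0]  # skip flat or shrinking areas
    return sorted(growing, key=gains.get, reverse=True)[:top_n]


def emerging_teams(previous: set[str], current: set[str]) -> list[str]:
    """Hypothetical helper: teams active this period that were not active last period."""
    return sorted(current - previous)


# Illustrative active-user counts per product area; not real data.
last_period = {"reports": 40, "alerts": 10, "exports": 25}
this_period = {"reports": 42, "alerts": 30, "exports": 33, "api": 5}
print(top_growing_areas(last_period, this_period))         # ['alerts', 'exports']
print(emerging_teams({"sales"}, {"sales", "marketing"}))   # ['marketing']
```

Absolute gain favors areas with more seats in play; a percentage gain would instead favor small areas that are just starting out.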

## Renewal / Retention Call

**Goal:** Secure the renewal and address any risk to it.

- Check the engagement trend, open support tickets, and champion status
- Quantify the value delivered (usage stats, outcomes) to justify the renewal
- Raise risk signals before the customer does, and have a retention offer ready if needed
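
The three pre-call checks (engagement, tickets, champion) can be turned into a list of risks to raise. A minimal sketch, assuming a 10% engagement drop counts as a decline; that threshold, `renewal_risks`, and its parameters are hypothetical.

```python
def renewal_risks(engagement_change: float, open_tickets: int,
                  champion_active: bool, decline_threshold: float = -0.10) -> list[str]:
    """Hypothetical helper: list the risks to address on a renewal call.

    engagement_change is the fractional change vs. the prior period (-0.25 = down 25%).
    The -0.10 default threshold is an assumption; tune it per account.
    """
    risks = []
    if engagement_change <= decline_threshold:
        risks.append(f"engagement down {abs(engagement_change):.0%}")
    if open_tickets > 0:
        risks.append(f"{open_tickets} open ticket(s)")
    if not champion_active:
        risks.append("champion inactive")
    return risks


# Illustrative inputs; not real account data.
print(renewal_risks(-0.25, 2, champion_active=True))
# ['engagement down 25%', '2 open ticket(s)']
```

A non-empty result suggests preparing the retention offer before the call.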

## QBR (Quarterly Business Review)

**Goal:** Review progress, align on strategy, and deepen the executive relationship.

- Analyze 90-day signal trends and breadth of adoption across teams
- Lead with business outcomes, not feature usage, and surface 1-2 surprising stats
- Bring a forward-looking agenda and next-quarter goals
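
The 90-day trend and adoption breadth can be computed from dated signals. This sketch assumes signals arrive as `(date, team)` pairs, splits the window into three 30-day buckets, and defines breadth as active teams over total teams; those choices, `qbr_summary`, and the sample events are assumptions.

```python
from datetime import date


def qbr_summary(events: list[tuple[date, str]], as_of: date,
                total_teams: int) -> tuple[list[int], float]:
    """Hypothetical helper: (signal counts per 30-day bucket, oldest first; breadth)."""
    buckets = [0, 0, 0]  # assumed bucketing of the 90-day window
    active_teams = set()
    for day, team in events:
        age = (as_of - day).days
        if 0 <= age < 90:                # ignore future and out-of-window signals
            buckets[2 - age // 30] += 1  # age 0-29 lands in the newest (last) bucket
            active_teams.add(team)
    breadth = len(active_teams) / total_teams if total_teams else 0.0
    return buckets, breadth


# Illustrative events; not real data. The December signal falls outside the window.
events = [
    (date(2023, 12, 1), "ops"),
    (date(2024, 1, 10), "sales"),
    (date(2024, 2, 15), "sales"),
    (date(2024, 3, 20), "support"),
    (date(2024, 3, 28), "sales"),
]
print(qbr_summary(events, as_of=date(2024, 3, 31), total_teams=4))  # ([1, 1, 2], 0.5)
```

These counts are prep inputs; translate them into business outcomes before presenting them.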

## Save / Risk Call

**Goal:** Understand and reverse the account's negative trajectory.

- Identify specific decline signals (what dropped and when) and check for unresolved tickets
- Acknowledge the signals without getting defensive, and ask questions before presenting solutions
- Have a concrete action plan ready
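
"What dropped and when" can be sketched by comparing each week to a trailing average. The four-week window, the 20% threshold, `find_declines`, and the sample metrics are all assumptions for illustration.

```python
from statistics import mean


def find_declines(weekly: dict[str, list[float]], window: int = 4,
                  threshold: float = 0.20) -> dict[str, int]:
    """Hypothetical helper: map each declining metric to the first week index it dropped.

    A drop means falling at least `threshold` below the mean of the previous
    `window` weeks. Both defaults are assumptions.
    """
    declines = {}
    for metric, values in weekly.items():
        for week in range(window, len(values)):
            baseline = mean(values[week - window:week])
            if baseline > 0 and values[week] <= baseline * (1 - threshold):
                declines[metric] = week
                break  # keep only the first drop per metric
    return declines


# Illustrative weekly counts, oldest first; not real data.
usage = {
    "logins": [100, 104, 98, 98, 70, 65],
    "exports": [20, 21, 19, 20, 19, 20],
}
print(find_declines(usage))  # {'logins': 4}
```

Matching the drop week against ticket dates can point to questions worth asking on the call. A trailing average can miss a slow, steady decline, so review the full trend as well.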
