---
name: compose-outreach
description: "Generate personalized outreach messages using Common Room signals, and enroll the contact in a sequence when the seller wants to send. Triggers on 'draft outreach to [person]', 'write an email to [name]', 'compose a message for [contact]', 'enroll [person] in [sequence]', 'send this', 'add them to a sequence', or any outreach drafting request."
---

# Compose Outreach

**Company context** means what the user's company sells and who it sells to (its ideal customer profile, or ICP). Load it only when a step uses it (fit, ICP or positioning), not for plain lookups. `Me.company` gives the company's name, domains and a summary. If that's empty, look the company up as an Organization, then search the web. If neither helps, ask the user, at most once per session.
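
A minimal sketch of that fallback order, assuming each source (`Me.company`, the Organization lookup, web search) is wrapped in a function that returns text or nothing. The function name and the `session` dict are hypothetical, not Common Room APIs.

```python
from typing import Callable, Optional

# Assumption: each source is wrapped as a callable returning text or None.
Lookup = Callable[[], Optional[str]]


def resolve_company_context(
    lookups: list[Lookup], ask_user: Lookup, session: dict
) -> Optional[str]:
    """Hypothetical helper: try each source in order, then ask the user once."""
    for lookup in lookups:  # e.g. Me.company, Organization, web search
        context = lookup()
        if context:
            return context
    # Cache the answer, even an empty one, so the user is asked only once.
    if "user_answer" not in session:
        session["user_answer"] = ask_user()
    return session["user_answer"]
```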

## Outreach Process

### Step 1: Look Up the Target

Retrieve the target company and/or contact from Common Room: recent product activity and engagement, community activity, third-party intent signals (job postings, news, funding) and relationship history (prior contact, meetings, email opens).

If the user named a person, research that contact. If only a company was given, pick the best contact by title, engagement and role.

Contacts who have opted out are left out, so they can't be researched, drafted for or enrolled here.
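
One way to pick a contact when only a company is given, as a sketch. The `Contact` fields, the keyword sets and the priority order (title, then engagement, then role) are assumptions, and the input list is assumed to already exclude opted-out contacts.

```python
from dataclasses import dataclass
from typing import Optional


@dataclass
class Contact:
    # Hypothetical fields, not the Common Room schema.
    name: str
    title: str
    role: str
    engagement: int  # assumed count of recent activities


def pick_contact(
    contacts: list[Contact], title_keywords: set[str], buyer_roles: set[str]
) -> Optional[Contact]:
    """Return the best-fitting contact, or None if the list is empty."""

    def fit(contact: Contact) -> tuple[bool, int, bool]:
        title = contact.title.lower()
        title_match = any(word.lower() in title for word in title_keywords)
        # Assumed priority: tuples compare title first, then engagement, then role.
        return (title_match, contact.engagement, contact.role in buyer_roles)

    return max(contacts, key=fit, default=None)
```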

### Step 2: Web Search for External Hooks (If Common Room Signals Are Thin)

When Common Room returns strong signals, use them and skip web search. When the signals are thin, or the user asks for external hooks, search:
- `"[company name]" funding OR acquisition OR launch OR announcement`, limited to the last 30 days
- `"[contact full name]" "[company name]"`, for recent articles, interviews, posts or talks

Prefer hooks under two weeks old that are public and signal change (growth, new role, new product, new market).
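
A minimal sketch that builds the two queries and sorts results so preferred hooks come first. `SearchHit` and its flags are hypothetical; judging whether a result is public or signals change is assumed to happen before this step, and the 30-day window is assumed to be set in the search tool.

```python
from dataclasses import dataclass
from datetime import date
from typing import Optional


@dataclass
class SearchHit:
    # Hypothetical shape for one web search result.
    summary: str
    published: date
    is_public: bool
    signals_change: bool  # growth, new role, new product, new market


def build_queries(company: str, contact: Optional[str] = None) -> list[str]:
    """Return the company query, plus the contact query when a name is known."""
    queries = [f'"{company}" funding OR acquisition OR launch OR announcement']
    if contact:
        queries.append(f'"{contact}" "{company}"')
    return queries


def order_hits(hits: list[SearchHit], today: date) -> list[SearchHit]:
    """Sort preferred hooks first, newest first within each group."""

    def sort_key(hit: SearchHit) -> tuple[bool, int]:
        age = (today - hit.published).days
        preferred = age < 14 and hit.is_public and hit.signals_change
        return (not preferred, age)  # False sorts before True

    return sorted(hits, key=sort_key)
```

Sorting rather than filtering keeps older results available as a fallback.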

### Step 3: Spark (If Available)

Read the contact's Spark summary (`sparkSummary`) for persona, background and influence signals, and use it to set tone and angle.

### Step 4: Identify the Best Hooks

Pick the 1–3 strongest hooks, ranked by:
- **Recency:** within the last 7–14 days
- **Specificity:** a concrete action they took, such as a community question or a new hire wave, not "I noticed you're a customer" or an industry trend
- **Relevance:** how closely it ties to what the user's product delivers
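
The ranking can be sketched as a simple additive score. The 0–2 scales, the equal weights and the `Hook` fields are assumptions for illustration; specificity and relevance are assumed to be judged per hook beforehand.

```python
from dataclasses import dataclass
from datetime import date


@dataclass
class Hook:
    # Hypothetical fields with assumed 0-2 scales.
    summary: str
    observed: date
    specificity: int  # 0 = generic, 2 = a concrete action they took
    relevance: int  # 0 = unrelated, 2 = directly tied to the product


def recency_score(observed: date, today: date) -> int:
    """Score 2 within 7 days, 1 within 14 days, otherwise 0."""
    age = (today - observed).days
    if age <= 7:
        return 2
    return 1 if age <= 14 else 0


def top_hooks(hooks: list[Hook], today: date, limit: int = 3) -> list[Hook]:
    """Drop generic hooks and return up to `limit` by total score."""
    concrete = [hook for hook in hooks if hook.specificity > 0]
    # Assumption: the three criteria carry equal weight.
    concrete.sort(
        key=lambda h: recency_score(h.observed, today) + h.specificity + h.relevance,
        reverse=True,
    )
    return concrete[:limit]
```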

### Step 5: Generate All Three Formats

Write an email, a call script and a LinkedIn message from the strongest hooks. Label each one clearly and follow `references/outreach-formats-guide.md`. Keep the tone warm and conversational for inbound or community signals, and more formal for cold or executive outreach. When company context is available, ground the value bridge in the user's product and positioning.
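
The tone rule as a minimal sketch. The source labels are hypothetical.

```python
# Hypothetical labels for signals that call for a warmer tone.
WARM_SOURCES = {"inbound", "community"}
# Hypothetical labels for outreach that calls for a more formal tone.
FORMAL_SOURCES = {"cold", "executive"}


def pick_tone(signal_source: str) -> str:
    """Return "warm" for inbound or community signals, "formal" for cold or executive outreach."""
    if signal_source in WARM_SOURCES:
        return "warm"
    if signal_source in FORMAL_SOURCES:
        return "formal"
    raise ValueError(f"No tone rule for {signal_source!r}")
```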

### Step 6: Annotate Your Choices

After the drafts, add 2–4 sentences: which signals were used and why, any assumptions, and alternative angles.

Then offer: "Want me to enroll [Name] in a sequence with this angle?"

### Step 7: Enroll (When the Seller Wants to Send)

Run this step only when the seller asks to send or enroll. Never enroll unasked.

1. **Check that the contact is saved.** Enrollment needs a Common Room contact ID. If the target came from web search or Prospector, offer to save them with `commonroom_create_object` first.
2. **Pick the sequence.** List enrollment destinations with `commonroom_list_action_destinations` (action `enroll_in_sequence`). Recommend the one whose name or steps fit the hook from Step 4, and say why. Ask for the sending mailbox when the provider needs one; Zoom Engage sends as the seller by default. If the Sequences category is disabled, stop and say a workspace admin can allow it.
3. **Reconcile the messages.** If the destination uses RoomieAI prompts, get each contact's draft with `commonroom_get_message_drafts` (up to 10 contacts per call). Compare each draft with the hook, and propose edits that work the hook in while keeping the admin's prompt and voice. Show the final snippets and tell the seller two things: the snippets fill RoomieAI slots in the sequence's own template (they are not the whole email), and edits stay on the contact, so later enrollments use them too. If the destination has no RoomieAI prompts, say that the sequence's existing content is sent, not the email drafted here.
4. **Enroll.** One approval covers the contacts, sequence, sender and final snippets. Call `commonroom_enroll_in_sequence` with `contactIds` and the edited messages. Say that this sends real outreach on the sequence's schedule.
5. **Check.** Read `commonroom_list_action_logs` with the `runId` and report each contact's outcome: succeeded, failed (with the reason) or pending. Don't retry automatically: a repeat starts a new run and can enroll contacts twice. Offer to rerun only the failed contacts, and do so only after the seller agrees.

If the request covers more than 10 contacts, or gives a filter instead of names, hand off to `contact-actions`.
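
The gates that come before an enrollment call can be sketched as one ordered check. `EnrollRequest`, its fields, the returned labels and the exact order of checks are assumptions for illustration.

```python
from dataclasses import dataclass
from typing import Optional


@dataclass
class EnrollRequest:
    # Hypothetical state gathered during the conversation.
    contact_ids: list[Optional[str]]  # None = not yet saved in Common Room
    seller_asked: bool
    uses_filter: bool = False
    sequences_enabled: bool = True
    needs_mailbox: bool = False
    mailbox: Optional[str] = None
    approved: bool = False


def next_step(request: EnrollRequest) -> str:
    """Return the first unmet gate, or "enroll" when all of them pass."""
    if not request.seller_asked:
        return "do not enroll"
    if request.uses_filter or len(request.contact_ids) > 10:
        return "hand off to contact-actions"
    if None in request.contact_ids:
        return "offer to save contacts"
    if not request.sequences_enabled:
        return "stop: a workspace admin can allow Sequences"
    if request.needs_mailbox and not request.mailbox:
        return "ask for sending mailbox"
    if not request.approved:
        return "request approval"
    return "enroll"
```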

## Output Format

```
## Outreach for [Name / Company]

### 📧 Email

**Subject:** [Subject line]

[Email body — 3–5 sentences]

---

### 📞 Call Script

**Opening:**
[Opening line — conversational, 1–2 sentences]

**Value Bridge:**
[Why you're calling and why now — 2–3 sentences tied to a signal]

**Ask:**
[Single, low-friction ask — e.g., 15-minute call, specific question]

---

### 💼 LinkedIn Message

[Under 300 characters. Warm, personal, no pitch.]

---

### Signal Notes
[2–4 sentences: which signals were used, why, and any alternative angles]
```

After enrollment (Step 7), add:

```
### Enrollment
**Sequence:** [name] ([provider]) · **Sender:** [mailbox]
**Why this sequence:** [one sentence tied to the hook]

| Contact | RoomieAI field | Final message | Edited? |
|---|---|---|---|

**Result:** [succeeded / failed with reason / pending] per contact
```
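
A rough sketch for checking drafts against the length limits in the outreach template. The section keys are hypothetical, and the sentence count is an approximation that treats `.`, `!` or `?` followed by whitespace or end of text as a sentence end, so abbreviations can inflate it.

```python
import re

# Sentence ranges from the template; the keys are hypothetical labels.
SENTENCE_LIMITS = {
    "email_body": (3, 5),
    "opening": (1, 2),
    "value_bridge": (2, 3),
    "signal_notes": (2, 4),
}


def count_sentences(text: str) -> int:
    """Approximate count: terminal punctuation before whitespace or the end."""
    return len(re.findall(r"[.!?]+(?:\s|$)", text.strip()))


def check_drafts(drafts: dict[str, str]) -> list[str]:
    """Return the keys of sections that fall outside their limits."""
    problems = []
    for key, (low, high) in SENTENCE_LIMITS.items():
        if key in drafts and not low <= count_sentences(drafts[key]) <= high:
            problems.append(key)
    # The LinkedIn message must be under 300 characters.
    if len(drafts.get("linkedin", "")) >= 300:
        problems.append("linkedin")
    return problems
```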

## When Signal Data Is Sparse

If Common Room returns little on the target (no activity, no scores, no Spark), web search becomes the personalization source. If that also returns little, don't draft: show only what was found, say what's missing, and ask the user for prior-conversation context or a reason to reach out now. Never reference a signal that Common Room or web search didn't return, and don't offer enrollment without a real hook.
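
A minimal sketch of this fallback, assuming "little" means no usable hook at all; that threshold, the function names and the returned fields are hypothetical.

```python
def plan_outreach(cr_hooks: list[str], web_hooks: list[str]) -> dict:
    """Decide whether to draft, and from which hooks."""
    # Assumption: an empty list stands for "returned little".
    hooks = cr_hooks or web_hooks
    has_hook = bool(hooks)
    return {
        "hooks": hooks,
        "draft": has_hook,
        "offer_enrollment": has_hook,
        "ask_user_for_context": not has_hook,
    }


def unsupported_signals(cited: list[str], found: list[str]) -> list[str]:
    """Return cited signals that neither source returned (exact match)."""
    known = set(found)
    return [signal for signal in cited if signal not in known]
```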

## Reference Files

- **`references/outreach-formats-guide.md`**: detailed format rules, examples and tone guidelines for each channel
