# Outreach Formats — Guidelines and Examples

## Email

### Structure
- **Subject line:** 4-8 words, specific and curiosity-inducing. Reference the hook (the signal that prompted the outreach) directly.
- **Opening:** Acknowledge the specific signal. Start with "You", "Your team", "Saw that", "Noticed" — not "I".
- **Value Bridge:** 1-2 sentences connecting their signal to something you can help with. Be concrete.
- **Ask:** Single, specific, low-friction next step.
- **Total length:** 3-5 sentences in a single paragraph.
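
The countable rules in this list can be checked mechanically before a draft goes out. A minimal sketch, assuming sentences end in `.`, `!`, or `?` followed by whitespace and that a blank line marks a new paragraph; the `check_email` helper is hypothetical.

```python
import re


def check_email(subject: str, body: str) -> list[str]:
    """Hypothetical helper: return the structural rules a draft breaks."""
    problems = []
    text = body.strip()

    # Subject line: 4-8 whitespace-separated words.
    if not 4 <= len(subject.split()) <= 8:
        problems.append("subject should be 4-8 words")

    # Opening: must not start with "I" (this also catches "I'm" and "I've").
    if re.match(r"I\b", text):
        problems.append('opening starts with "I"')

    # Assumption: a sentence ends in . ! or ? followed by whitespace.
    sentences = [s for s in re.split(r"(?<=[.!?])\s+", text) if s]
    if not 3 <= len(sentences) <= 5:
        problems.append("body should be 3-5 sentences")

    # Assumption: a blank line separates paragraphs.
    if re.search(r"\n\s*\n", text):
        problems.append("body should be a single paragraph")

    return problems
```

An empty list only means the structure fits. Whether the value bridge is concrete and the ask is low-friction still takes a read-through, and abbreviations like "e.g." can inflate the sentence count.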

### Example

> Subject: Question about your [feature] usage
>
> Noticed your team has been deep in [feature] recently — you've hit [usage metric] in the last two weeks. That usually means teams are running into [common blocker] around this stage. Happy to walk through how [similar company] handled it if useful. 15 minutes this week?

---

## Call Script

Three parts, used as a guide rather than read word for word:

**Opening (10-15 seconds):** State your name and company, then reference the specific hook immediately.

**Value Bridge (20-30 seconds):** Explain why this is worth their time *right now*, tied to a concrete outcome.

**Ask (10 seconds):** Single, specific, low-friction — e.g., "Do you have 15 minutes to explore if that's relevant?"

---

## LinkedIn Message

### Constraints
- **300 characters maximum** (platform limit is 400 — we target 300 to prevent overruns)
- No attachments, no links in the first message
- No pitch — just open a door
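
The length and link constraints are easy to miss by eye. A minimal sketch of a pre-send check, assuming characters are counted the way Python's `len` counts them (the platform may count emoji differently) and that links start with `http://`, `https://`, or `www.`; the `check_linkedin` helper is hypothetical.

```python
import re

MAX_CHARS = 300  # target length from this guide

# Assumption: links begin with http://, https://, or www.
LINK_PATTERN = re.compile(r"https?://|www\.", re.IGNORECASE)


def check_linkedin(message: str) -> list[str]:
    """Hypothetical helper: return the first-message constraints a draft breaks."""
    problems = []
    text = message.strip()

    # Assumption: len() (Unicode code points) approximates the platform's count.
    if len(text) > MAX_CHARS:
        problems.append(f"{len(text) - MAX_CHARS} characters over the limit")

    if LINK_PATTERN.search(text):
        problems.append("contains a link")

    return problems
```

Run it after the placeholders are filled in, since real names and topics change the length. The "no pitch" rule is a judgment call and is not covered.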

### Structure
- Personal acknowledgment (what you noticed about them)
- One brief sentence on why you reached out
- Soft invitation to connect or respond

### Example

> Saw your post about [topic] in [community] — our team has been thinking about the same problem. Would love to share what we've learned. Open to a quick chat?

---

## Tone Calibration by Context

| Context | Tone | Approach |
|---------|------|----------|
| Inbound / trial / active community member | Warm, helpful, collaborative | Lead with their activity, offer help |
| Cold outreach (no prior relationship) | Professional, respectful, brief | Lead with signal, be direct about why now |
| Re-engagement (went dark) | Casual, low-pressure | Short, acknowledge the gap, easy ask |
| Executive outreach | Formal, concise, outcome-focused | Lead with business impact, not product |
| Champion job change | Warm, congratulatory | Celebrate them, then gently explore the new opportunity |

---

## What to Avoid (All Channels)

- Starting with filler ("I hope this email finds you well") or defensive language ("I know you're busy but...")
- Multi-paragraph messages with multiple asks
- Vague subject lines like "Following up" or "Quick question"
- Fabricated familiarity ("I've been following your company for a while...")
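
The stock phrases in this list can be caught with a simple substring scan. A minimal sketch, assuming case-insensitive matching against only the examples quoted above; the `flag_phrases` helper and its category labels are hypothetical.

```python
# Assumption: only the example phrases from this guide; extend as needed.
FLAGGED_PHRASES = {
    "filler": "i hope this email finds you well",
    "defensive language": "i know you're busy",
    "fabricated familiarity": "i've been following your company",
}
VAGUE_SUBJECTS = {"following up", "quick question"}


def flag_phrases(body: str, subject: str = "") -> list[str]:
    """Hypothetical helper: return the categories of phrasing to avoid found in a draft."""
    # Lowercase and convert curly apostrophes so both forms match.
    text = body.lower().replace("\u2019", "'")
    found = [label for label, phrase in FLAGGED_PHRASES.items() if phrase in text]

    # Flag the subject only when it is exactly one of the vague lines,
    # ignoring case, surrounding whitespace, and trailing punctuation.
    if subject.strip().lower().rstrip(".!?") in VAGUE_SUBJECTS:
        found.append("vague subject")

    return found
```

A scan like this misses paraphrases and cannot count asks, so a clean result is not proof that the draft is good.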
