---
name: contact-actions
description: "Act on a set of contacts (named contacts, a segment, a filter, or everyone showing a signal): build and clean the audience, preview it, then enroll the contacts in a sequence or Salesforce campaign, add them to a call list, or export them to the CRM, and report results for every contact. Also checks how earlier runs went. Triggers on 'put everyone who [signal] into [sequence]', 'enroll [contacts] in [sequence]', 'push [segment] to the call list', 'run a call blitz on [signal]', 'export [contacts] to Salesforce', 'did that go through', 'why did [contact] fail'."
---

# Contact Actions

Turn an audience into an action. The value lies in getting the audience right (who qualifies, who must be left out) and in matching the action to the signal. The action itself is one step, and every run ends with a result for each contact.

For one to ten named contacts who need personalized messages, use compose-outreach, which drafts the messages first and then enrolls the contacts.

**Company context** means what the user's company sells and who it sells to (its ICP). Load it only when a step uses it (fit, ICP or positioning), not for plain lookups. `Me.company` gives the company's name, domains and a summary; if that's empty, look the company up as an Organization, then search the web; if neither helps, ask the user once per session.
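A minimal sketch of that fallback order, including the once-per-session limit on asking. The function name, the three callables and the `session` keys are hypothetical stand-ins; only `Me.company` comes from this skill.

```python
def load_company_context(me, lookup_organization, search_web, ask_user, session):
    """Return company context, or None if no source provides it.

    Hypothetical: lookup_organization, search_web and ask_user are no-argument
    callables that return a dict or None; session is a per-conversation dict.
    """
    # Reuse context already found earlier in this session.
    if session.get("company_context"):
        return session["company_context"]

    # `or` stops at the first non-empty source, so later lookups are skipped.
    context = me.get("company") or lookup_organization() or search_web()

    # Ask only when every lookup came back empty, and only once per session.
    if not context and not session.get("asked_user"):
        session["asked_user"] = True
        context = ask_user()

    if context:
        session["company_context"] = context
        return context
    return None
```

The `asked_user` flag is set before asking, so a seller who skips the question is not asked again.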

## Step 0: Load Context

Fetch the `Me` object for the user's segments. Default the audience to "My Segments" unless the seller asks for a wider one.

## Step 1: Define the Audience

The run takes exactly one of:
- **Named contacts (1–50):** find their contact IDs with commonroom_list_objects. Anyone not in Common Room must be saved first with commonroom_create_object. Champions who changed jobs come from the moves the seller approved in watchlist; pass them as named contacts.
- **A segment, filter or signal (up to 1,000):** build a contact filter. Check field names and values with commonroom_get_catalog; never guess them.

| Seller says | Filter on |
|-------------|-----------|
| "visited the pricing page this week" | contact web visits to /pricing in the last 7 days |
| "high intent" | lead score percentile, intent topics, or the workspace's intent score |
| "in the Enterprise segment" | segment membership |
| "attended the webinar" | activity type and date, or the segment the list was saved to |
| "at ICP accounts" | organization filters for the ICP from the company context |

If the signal is ambiguous ("engaged contacts"), propose a concrete filter and confirm it.
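The audience rules in this step can be sketched as a check run before any action. The function and the returned keys are this example's own; real field names come from commonroom_get_catalog.

```python
MAX_NAMED_CONTACTS = 50


def build_audience(contact_ids=None, contact_filter=None, catalog_fields=()):
    """Return exactly one audience form, or raise ValueError.

    contact_filter is a {"type": "and", "clauses": [...]} dict with clauses like
    {"type": "stringFilter", "field": ..., "params": {"op": ..., "value": ...}},
    and catalog_fields holds the field names the catalog returned.
    """
    # Both given, or neither given, is invalid.
    if (contact_ids is None) == (contact_filter is None):
        raise ValueError("pass named contacts or a filter, not both or neither")

    if contact_ids is not None:
        if not 1 <= len(contact_ids) <= MAX_NAMED_CONTACTS:
            raise ValueError("named runs take 1 to 50 contacts")
        return {"contact_ids": list(contact_ids)}

    # Reject any field name the catalog does not list instead of guessing.
    unknown = {clause["field"] for clause in contact_filter["clauses"]} - set(catalog_fields)
    if unknown:
        raise ValueError(f"not in catalog: {sorted(unknown)}")
    return {"filter": contact_filter}
```

This checks field names only; values need the same check against the catalog.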

## Step 2: Clean the Audience (Filter Runs)

Add these exclusions unless the seller says otherwise, and list the ones you added:
- **Customers:** for net-new outreach
- **Teammates**
- **Unreachable:** contacts without the email (sequences) or phone (call lists) the destination needs
- **Recently sequenced:** contacts sent to a sequence in the last 30 days, where the workspace exposes that as a filter

If an exclusion can't be expressed as a filter in this workspace, say so instead of skipping it silently.

Contacts who have opted out are left out of every audience, so they won't appear in previews and can't be enrolled, added to a call list or exported.
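A minimal sketch of how the default exclusions split into those added to the filter and those to flag to the seller. The exclusion labels, the `destination` values and the parameter names are hypothetical, not Common Room filter names.

```python
def plan_exclusions(destination, net_new, filterable, waived=()):
    """Return (added, unsupported) lists of exclusion labels.

    Hypothetical labels: filterable is what this workspace can express as a
    filter; waived is what the seller asked to leave in the audience.
    """
    wanted = []
    if net_new:
        wanted.append("customers")
    wanted.append("teammates")

    # The required contact detail depends on the destination.
    if destination == "sequence":
        wanted.append("missing_email")
    elif destination == "call_list":
        wanted.append("missing_phone")
    wanted.append("sequenced_last_30_days")

    wanted = [name for name in wanted if name not in waived]
    added = [name for name in wanted if name in filterable]
    # These can't be filtered here, so they must be reported, not dropped silently.
    unsupported = [name for name in wanted if name not in filterable]
    return added, unsupported
```

Opt-outs have no label here because they never reach the audience in the first place.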

## Step 3: Preview (Filter Runs)

Run commonroom_list_objects with the final filter, and include `"recordCount"` in properties to get the total. Show the count, a plain-language filter summary, the exclusions, and 5–10 sample rows with the signal that qualified each contact. If more than 1,000 contacts match, narrow the filter, because the action refuses runs above that limit. If fewer than 5 match, offer to widen it.
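The two thresholds can be sketched as a small decision on the total. The function name and return labels are hypothetical; the limits are the ones stated in this step.

```python
MAX_FILTER_RUN = 1000  # runs above this are refused
MIN_USEFUL_MATCHES = 5  # below this, offer a wider filter


def preview_next_step(record_count):
    """Map the previewed total to a next step (hypothetical labels)."""
    if record_count > MAX_FILTER_RUN:
        return "narrow"
    if record_count < MIN_USEFUL_MATCHES:
        return "offer_to_widen"
    return "continue"
```

Exactly 1,000 and exactly 5 matches both continue.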

## Step 4: Pick the Action, Destination and Sender

| Goal | Action | Sends messages? |
|------|--------|-----------------|
| Sequence, cadence or flow (Outreach, Salesloft, HubSpot, Gong, Apollo, Groove, Nooks, Smartlead, Zoom Engage) | enroll_in_sequence | Yes, now and on the sequence's schedule |
| HubSpot workflow | enroll_in_sequence | Runs the workflow's own automation (property updates, tasks, emails); describe it as that, not as an email send |
| Salesloft AI email task (a RoomieAI email the owner reviews and sends from Salesloft) | enroll_in_sequence | No; the rep sends it |
| Salesforce campaign | enroll_in_sequence | Can start the customer's own automation |
| Dialer call list | add_to_call_list | No |
| Create or update in the CRM | export_to_crm | No; overwrites fields on existing records |
| Add people to Outreach as prospects, without a sequence | export_to_crm | No |

Call commonroom_list_action_destinations for that action:
- `kind: provider` lists connected providers (for a CRM export, the provider ID is the destination)
- `kind: destination` lists that provider's sequences, campaigns or call lists
- `kind: sender` lists who can send

Sender rules:
- **Enrollment in Apollo, HubSpot, Groove, Nooks, Outreach, Salesloft or Gong:** needs a sender
- **Zoom Engage:** sends as the seller by default
- **Salesloft AI email task:** needs the Salesloft user whose queue gets it
- **HubSpot workflows:** take no sender
- **export_to_crm to Salesloft or Outreach:** needs the Salesloft user or Outreach mailbox that will own the people

For Gong, HubSpot, Outreach and Zoom Engage, pass the sender when listing destinations so personal flows and sequences show up.
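A minimal sketch of the sender rules as a lookup, showing that the special cases must be checked before the general provider rule. The lowercase provider keys, the `variant` values and the return labels are assumptions; combinations this skill does not cover return `"unspecified"` rather than a guess.

```python
# Hypothetical provider keys; real IDs come from `kind: provider`.
ENROLL_NEEDS_SENDER = {
    "apollo", "hubspot", "groove", "nooks", "outreach", "salesloft", "gong",
}
EXPORT_OWNER = {"salesloft": "salesloft_user", "outreach": "outreach_mailbox"}


def sender_rule(action, provider, variant=None):
    """Return which sender the run needs (hypothetical labels)."""
    if action == "export_to_crm":
        return EXPORT_OWNER.get(provider, "unspecified")
    if action != "enroll_in_sequence":
        return "unspecified"

    # Special cases first: both providers also appear in the general set.
    if provider == "hubspot" and variant == "workflow":
        return "none"
    if provider == "salesloft" and variant == "ai_email_task":
        return "salesloft_queue_owner"

    if provider == "zoom_engage":
        return "seller_by_default"
    if provider in ENROLL_NEEDS_SENDER:
        return "required"
    return "unspecified"
```

For an `"unspecified"` result, check what `kind: sender` returns for that provider.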

Recommend one destination and say why. If the action category isn't allowed, stop: a workspace admin can allow it under Settings > OAuth clients > Allowed actions.

## Step 5: Messages (Enrollment, Named Contacts)

If the destination uses RoomieAI prompts, offer to review messages first. Fetch drafts with commonroom_get_message_drafts, 10 contacts per call until every named contact is covered, and apply the seller's edits. Edits are saved on the contact and reused in later enrollments. Filter runs can't carry edits; RoomieAI writes messages at send time for contacts without a saved edit. Tell the seller this before a filter run.

For a Salesloft AI email task, drafts are a preview only: omit messages from the run, and tell the seller to edit the email in Salesloft before sending.
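A minimal sketch of fetching drafts in batches and deciding whether edits go into the run. `get_drafts` is a hypothetical wrapper around commonroom_get_message_drafts, assumed to return a dict of contact ID to draft; the other names are hypothetical too.

```python
DRAFT_BATCH_SIZE = 10


def collect_drafts(contact_ids, get_drafts):
    """Fetch drafts 10 contacts at a time until all are covered."""
    drafts = {}
    for start in range(0, len(contact_ids), DRAFT_BATCH_SIZE):
        batch = contact_ids[start:start + DRAFT_BATCH_SIZE]
        # Assumption: get_drafts(batch) returns {contact_id: draft_text}.
        drafts.update(get_drafts(batch))
    return drafts


def messages_for_run(edits, is_named_run, is_salesloft_ai_task):
    """Return the edits to send with the run, or None to omit messages."""
    # Filter runs can't carry edits; Salesloft AI tasks treat drafts as a preview.
    if not is_named_run or is_salesloft_ai_task:
        return None
    return edits or None
```

A full run of 50 named contacts takes five draft calls.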

## Step 6: Confirm and Run

Never run without the seller's approval. One approval covers the audience (or count and filter), action, destination, sender and any edited messages. The request for approval also states what can't be undone for that destination:
- A sequence, cadence or flow sends real outreach now and on its schedule
- A HubSpot workflow runs its own automation and can send emails on its own
- A Salesloft AI email task queues an email for the rep to review and send
- A CRM export overwrites fields on existing records
- Edited RoomieAI messages stay on the contact for later enrollments
- RoomieAI writes any message without a saved edit at send time

For example:

> "Enroll 214 contacts in **Pricing Intent — Q4** (Outreach), sending from jane@acme.com. This sends real emails on the sequence's schedule. Go ahead?"

Then call commonroom_enroll_in_sequence or commonroom_push_contacts. Report the runId and any contacts rejected up front. Never chain a second run without asking.
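A minimal sketch of a single-use approval tied to the exact plan the seller saw. `Plan`, `ApprovalGate` and `start_run` are hypothetical, and routing call lists and CRM exports to commonroom_push_contacts is an assumption.

```python
from dataclasses import dataclass
from typing import Optional

# Assumption: call lists and CRM exports both go through commonroom_push_contacts.
TOOL_FOR_ACTION = {
    "enroll_in_sequence": "commonroom_enroll_in_sequence",
    "add_to_call_list": "commonroom_push_contacts",
    "export_to_crm": "commonroom_push_contacts",
}


@dataclass(frozen=True)
class Plan:
    """Hypothetical record of everything one approval covers."""
    audience: str
    action: str
    destination: str
    sender: Optional[str] = None
    messages: tuple = ()


class ApprovalGate:
    def __init__(self):
        self._approved = None

    def approve(self, plan):
        self._approved = plan

    def run(self, plan, start_run):
        # Any change to the plan after approval makes the comparison fail.
        if plan != self._approved:
            raise PermissionError("this exact plan has not been approved")
        # Spend the approval before starting, so a second run must ask again.
        self._approved = None
        return start_run(TOOL_FOR_ACTION[plan.action], plan)
```

Clearing the approval before the call means even a failed start can't be repeated without asking.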

## Step 7: Report Results

Read commonroom_list_action_logs with the runId, following `nextCursor` until `hasMore` is false, because a run can hold up to 1,000 contacts. Outcomes arrive after the run starts; if most are still pending, say so and offer to check again. Report in this format:

```
## [Action] — Results
**Run:** [runId] · [destination] · [N] contacts
- Succeeded: [N]
- Failed: [N]
- Pending: [N]

| Failure reason | Contacts | Fix |
|---|---|---|
```

Match each logged failure to its fix:

| Failure | Fix |
|---------|-----|
| Action category not allowed | A workspace admin allows it |
| Missing email or phone | Skip the contact, or find and save the detail first |
| Sender not allowed | Pick another sender the seller may use |
| Provider quota reached | Wait for the reset, then rerun the failed contacts |
| Permission denied | The seller needs export permission from an admin |

Only report reasons the log shows. Never retry automatically: a repeat starts a new run and can enroll contacts twice. Offer to rerun only the failed contacts once the cause is fixed and the seller agrees.

## Checking Earlier Runs

When "did that go through" or "why did [contact] fail" refers to a run started outside this conversation, read commonroom_list_action_logs by `contactId`, by `mine`, or by `workflowId` (find it by name with commonroom_list_workflows), and summarize the results as in Step 7.
