---
name: contact-research
description: "Research a specific person using Common Room data, including people not yet in your workspace. Triggers on 'who is [name]', 'look up [email]', 'research [contact]', 'is [name] a warm lead', 'what does [email] do', or any contact-level question."
---

# Contact Research

Profile one person from Common Room data. When the person isn't in Common Room, look them up in Prospector by name and company instead of stopping.

**Company context** means what the user's company sells and who it sells to (its ideal customer profile, or ICP). Load it only when a step uses it (fit, ICP or positioning), not for plain lookups. `Me.company` gives the company's name, domains and a summary. If that's empty, look the company up as an Organization, then search the web. If neither helps, ask the user, at most once per session.
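
A minimal sketch of that fallback order. The `CompanyContext` class and its four lookup callables are hypothetical stand-ins for reading `Me.company`, querying the Organization, searching the web and asking the user. Caching the result for the session is an assumption, used here to keep the question to one ask.

```python
from typing import Callable, Optional

# Hypothetical lookup: returns a summary string, or None/"" when it finds nothing.
Lookup = Callable[[], Optional[str]]


class CompanyContext:
    """Hypothetical helper: loads company context lazily, once per session."""

    def __init__(self, me_company: Lookup, organization: Lookup,
                 web_search: Lookup, ask_user: Lookup) -> None:
        # Sources in priority order; asking the user is the last resort.
        self._sources = [me_company, organization, web_search, ask_user]
        self._loaded = False
        self._value: Optional[str] = None

    def get(self) -> Optional[str]:
        if not self._loaded:
            # Assumption: cache even an empty result, so the user is never asked twice.
            self._loaded = True
            results = (source() for source in self._sources)
            # The generator is lazy, so sources after the first hit never run.
            self._value = next((value for value in results if value), None)
        return self._value
```

Nothing runs until `get()` is called, so a plain lookup never loads company context.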

## Step 1: Locate the Contact

Query Contact with commonroom_list_objects:

| What the user gives | Filter |
|---------------------|--------|
| Email address | `memberEmail` `eq` the full address (most reliable) |
| Name + company | `fullName` `like` the name and `companyWebsite` `eq` the company's domain; show the matches if several |
| Name only | `fullName` `like` the name; if several match, show a brief list and ask which |
| LinkedIn, Twitter/X or GitHub handle | No Contact filter takes a handle. Ask for an email, or a name and company |

If no match is found, say: "Common Room doesn't have a record for this person." Then:
- **Name and company given:** go to Step 1.5.
- **Email only:** use its domain as the company and ask for the name, then go to Step 1.5.
- **LinkedIn URL, Twitter/X or GitHub handle, or name only:** ask for whichever of name and company is missing, then go to Step 1.5. Prospector can't be searched by email or profile URL.
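
The table and the no-match rules can be sketched as two small functions. The field names and operators come from the table; the `(field, operator, value)` tuple shape and both function names are hypothetical, not the tool's actual request format.

```python
from typing import Optional

# Assumed filter shape for illustration: (field, operator, value).
Filter = tuple[str, str, str]


def contact_filters(email: Optional[str] = None, name: Optional[str] = None,
                    domain: Optional[str] = None) -> Optional[list[Filter]]:
    """Hypothetical helper: pick the most reliable Contact filter available."""
    if email:
        return [("memberEmail", "eq", email)]
    if name and domain:
        return [("fullName", "like", name), ("companyWebsite", "eq", domain)]
    if name:
        return [("fullName", "like", name)]
    return None  # Handle only: ask for an email, or a name and company.


def missing_for_prospector(email: Optional[str] = None, name: Optional[str] = None,
                           domain: Optional[str] = None) -> list[str]:
    """Hypothetical helper: what to ask for before Step 1.5."""
    if email and not domain:
        # The part after "@" stands in for the company.
        domain = email.rsplit("@", 1)[-1].lower()
    needed = {"name": name, "company": domain}
    return [label for label, value in needed.items() if not value]
```

An empty list from `missing_for_prospector` means Step 1.5 can start right away.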

## Step 1.5: Look Up People Not in Common Room

Search `ProspectorContact` with `fullName` `like` the name and `companyDomain` `eq` the company's domain, requesting `title`, `companyName`, `seniority` and `linkedInHandle`. If several match, show them and ask which. Reading Prospector adds nothing to the workspace.

If the person is found and their company isn't in Common Room, look up the company too: `ProspectorCompany` with `groupWebsite` `eq` the domain (exact match; `like` returns unrelated companies), requesting `description`, `employees`, `revenueRange`, `subIndustry`, `technologies` and `location`. Then produce the "Not in Common Room" output below. Prospector has no activity, scores or Spark, so skip Steps 2–5.

If not found, say so and offer a web search on their name and company.
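
A minimal sketch of the Prospector branches, assuming a hypothetical `list_objects(object_type, filters, properties)` wrapper that returns a list of records. The object types, fields and operators are the ones named in this step; the wrapper's signature and the `action` labels are assumptions.

```python
from typing import Any, Callable

PERSON_PROPS = ["title", "companyName", "seniority", "linkedInHandle"]
COMPANY_PROPS = ["description", "employees", "revenueRange",
                 "subIndustry", "technologies", "location"]

# Hypothetical wrapper signature: (object_type, filters, properties) -> records.
ListObjects = Callable[[str, list, list], list]


def prospector_lookup(list_objects: ListObjects, name: str, domain: str,
                      company_in_workspace: bool) -> dict[str, Any]:
    """Hypothetical helper: read-only lookup of a person and, if needed, their company."""
    people = list_objects(
        "ProspectorContact",
        [("fullName", "like", name), ("companyDomain", "eq", domain)],
        PERSON_PROPS,
    )
    if not people:
        return {"action": "offer_web_search"}
    if len(people) > 1:
        return {"action": "ask_which", "matches": people}

    company = None
    if not company_in_workspace:
        # Exact match only: "like" returns unrelated companies.
        found = list_objects("ProspectorCompany",
                             [("groupWebsite", "eq", domain)], COMPANY_PROPS)
        company = found[0] if found else None
    return {"action": "report", "person": people[0], "company": company}
```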

**Job changes (contacts already in Common Room).** `jobChangeDate` and `previousCompany` show a job change, and `currentCompany` carries the new company's `domain`; all three are fetched in Step 2. If the contact was a champion:

- Look up the new company in Common Room with commonroom_list_objects (owner, customer status, open opportunity). If it isn't there, use Prospector (`ProspectorCompany`, `groupWebsite` `eq` its domain, requesting `description`, `employees`, `revenueRange`, `subIndustry`, `technologies` and `location`).
- Rate its fit against the company context.
- If the new company is a customer or has an open opportunity, tell its owner instead of offering outreach. Otherwise, if it's worth acting on, offer outreach (compose-outreach) or enrollment (contact-actions).
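
The job-change decision can be sketched as ordered checks. The function name, boolean inputs and return labels are hypothetical; `worth_acting_on` is assumed to summarize the fit rating against the company context.

```python
from typing import Optional


def job_change_action(job_change_date: Optional[str], was_champion: bool,
                      is_customer: bool, has_open_opportunity: bool,
                      worth_acting_on: bool) -> str:
    """Hypothetical helper: next step after a known contact changes jobs."""
    if not job_change_date or not was_champion:
        return "no_action"
    # An existing relationship takes priority over fit: route to the owner.
    if is_customer or has_open_opportunity:
        return "tell_owner"
    # Assumption: worth_acting_on is derived from the fit rating.
    if worth_acting_on:
        return "offer_outreach_or_enrollment"
    return "no_action"
```

The owner check comes before the fit check, so a strong fit never triggers an outreach offer into an account that is a customer or has an open opportunity.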

## Step 2: Fetch Contact Properties

Call commonroom_get_catalog for the Contact properties this workspace has, then commonroom_list_objects with only the `properties` the question needs:

- `leadScores`: report the raw score or percentile, never a label.
- `recentActivities`: the contact's own activities (not your team's), newest first. For a set window (default: last 60 days), query Activity filtered on `contactId`, `activityTime` and `activityIsUserInitiated` true.
- `recentWebVisitsNumber` and `recentWebPages`: visit total and top 5 pages for the last 12 weeks.
- `sparkSummary`: the contact's Spark data (see Step 3). Also request `recentSparkSummaries` when the user asks how engagement has changed over time.
- `segments`, `tags`, `profiles`, `linkedInUrls`, `jobChangeDate`, `previousCompany`, `currentCompany`: segment membership, tags, profile links and job history.
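
A minimal sketch of narrowing the property list. The function name is hypothetical.

```python
def pick_properties(wanted: list[str], catalog: set[str]) -> list[str]:
    """Hypothetical helper: keep only properties this workspace's catalog lists."""
    return [prop for prop in wanted if prop in catalog]
```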

## Step 3: Read Spark (If Available)

Spark gives professional background, influence signals and a persona: Champion, Economic Buyer, Technical Evaluator, End User or Gatekeeper. If `sparkSummary` is null but real activity exists (recent actions, website visits), infer a persona from that activity and say it's inferred. With neither, the persona is Unknown; never guess one from title alone.
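
The precedence can be sketched as follows. `resolve_persona`, the `infer` callable and the source labels are hypothetical, and `spark_persona` is assumed to be the persona already read out of `sparkSummary`.

```python
from typing import Callable, Optional


def resolve_persona(spark_persona: Optional[str], signals: list[str],
                    infer: Callable[[list[str]], str]) -> tuple[str, str]:
    """Hypothetical helper: return (persona, where it came from)."""
    if spark_persona:
        return spark_persona, "spark"
    if signals:
        # Recent actions or website visits; the caller must say this is inferred.
        return infer(signals), "inferred"
    return "Unknown", "none"
```

Job title is deliberately not a parameter, so it can't be the sole basis for a persona.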

## Step 4: Assess Account Context

Pull a short snapshot of the contact's company: open opportunities, expansion or churn signals, whether other contacts there are active, and how this person's engagement compares to theirs.
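
One way to make the engagement comparison concrete, as a sketch: count each contact's activities over the same window and compare against the median. The function name, the use of activity counts and the choice of median are assumptions.

```python
from statistics import median
from typing import Any


def compare_engagement(own_count: int, peer_counts: list[int]) -> dict[str, Any]:
    """Hypothetical helper: compare one contact's activity count with colleagues'."""
    if not peer_counts:
        # No other contacts at the company, so there is nothing to compare.
        return {"active_peers": 0, "relative": None}
    # Assumption: the median, so one very active colleague doesn't skew the baseline.
    baseline = median(peer_counts)
    if own_count > baseline:
        relative = "above"
    elif own_count < baseline:
        relative = "below"
    else:
        relative = "equal"
    active = sum(1 for count in peer_counts if count > 0)
    return {"active_peers": active, "relative": relative}
```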

## Step 5: Identify Conversation Angles

Pick the 2–3 strongest hooks: a recent activity of their own, a page they visited that signals evaluation, a job change or company news, their Spark persona, or their role in an active deal.

## Output Format

Include only the sections that have returned data; omit the rest.

```
## [Contact Name] — Profile

**Overview**
[2 sentences: who they are, their role, and relationship status]

**Details**
- Title: [title]
- Company: [company]
- Email: [email]
- LinkedIn: [URL]
- Other profiles: [Twitter/X, GitHub, CRM link if available]

**Scores** [If scores returned]
[All scores as raw values or percentiles]

**Recent Activity** (last 60 days) [If activity returned]
[3–5 bullets with dates; lead with this, and flag it when the newest is over 30 days old]

**Website Visits** (last 12 weeks) [If visit data exists]
[Total visit count + list of pages visited]

**Spark Profile** [If Spark data is non-null]
[Persona type, background summary, influence signals]

**Segments** [If segments returned]
[List of segment names this contact belongs to]

**Account Context**
[1–2 sentences on their company's status]

**Conversation Starters**
[2–3 specific, signal-backed openers]
```

**Sparse data** (for example only name, title, email and tags; `sparkSummary` null): show only what was returned, list what's missing, and add any web findings on their name and company. Don't fill the template.
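
A minimal sketch of two rules from the template: omit empty sections while tracking what's missing, and flag activity whose newest entry is over 30 days old. Both function names and the section dictionary are hypothetical.

```python
from datetime import date
from typing import Optional


def render_sections(sections: dict[str, Optional[str]]) -> tuple[str, list[str]]:
    """Hypothetical helper: return (markdown for filled sections, missing titles)."""
    shown = [f"**{title}**\n{body}" for title, body in sections.items() if body]
    missing = [title for title, body in sections.items() if not body]
    return "\n\n".join(shown), missing


def is_stale(activity_dates: list[date], today: date, max_age_days: int = 30) -> bool:
    """Hypothetical helper: True when the newest activity is older than the limit."""
    if not activity_dates:
        return False  # No activity: the section is omitted, not flagged.
    return (today - max(activity_dates)).days > max_age_days
```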

**Not in Common Room (Step 1.5):**

```
## [Name] — Prospector (not in your workspace)

**Person:** [role, company — only fields returned]
**Company:** [employees, sub-industry, technologies, location — only fields returned]

**Next step:** "Want me to save [Name] as a contact in Common Room?"
```

If the user agrees, create the contact with commonroom_create_object, passing `prospectorContactId`.

Conversation starters, persona inferences and engagement assessments need real signals; don't produce them from sparse data or Prospector results.

**Saving.** Ask before every write, and show the fields and values. Contacts upsert, so saving one that already exists updates it. Never invent contact details. Report what was saved and anything rejected, with the reason.
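
A minimal sketch of the confirm-then-write rule. `confirm` and `create_object` are hypothetical stand-ins for asking the user and calling commonroom_create_object with `prospectorContactId`.

```python
from typing import Any, Callable, Optional


def save_contact(prospector_contact_id: str, fields: dict[str, Any],
                 confirm: Callable[[str, dict], bool],
                 create_object: Callable[[str, dict], dict]) -> Optional[dict]:
    """Hypothetical helper: write only what the user has seen and approved."""
    # Drop unknown values rather than filling them in.
    known = {key: value for key, value in fields.items() if value is not None}
    if not confirm(prospector_contact_id, known):
        return None  # Declined: nothing is written.
    # The caller reports what was saved and anything rejected from this result.
    return create_object(prospector_contact_id, known)
```

The user confirms the same values that get written, which matters because an upsert can update an existing contact.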

## Reference Files

- **`references/contact-signals-guide.md`** — full field descriptions, Spark persona guide, and conversation starter principles
