# Contact Signals — Interpretation Guide

## Contact Signal Types

### Activity Signals

| Signal | Interpretation |
|--------|---------------|
| Email open / reply | Aware of your org; a reply signals higher intent than an open |
| Meeting attended | Relationship established; note meeting type (demo, QBR, etc.) |
| Community post or reply | Has a question, problem, or idea; high engagement signal |
| Support ticket opened | Experiencing friction; an opportunity to show empathy |
| Documentation page visited | Researching a specific area; note which pages |
| Product login | Active user; check login frequency and recency |
| Event registered / attended | Strong engagement and intent signal |
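
Frequency and recency can be tallied per signal type. This is a minimal sketch, assuming activity arrives as `(signal, date)` pairs. The function `summarize_activity`, the signal names, the sample events, and the 30-day window are hypothetical, not part of any Common Room API.

```python
from datetime import date


def summarize_activity(events, today, window_days=30):
    """Hypothetical helper: frequency and recency for each signal type."""
    summary = {}
    for signal, day in events:
        age = (today - day).days
        entry = summary.setdefault(signal, {"count": 0, "days_since_last": age})
        # Recency: keep the smallest age seen for this signal
        entry["days_since_last"] = min(entry["days_since_last"], age)
        # Frequency: count only events inside the window (30 days is an assumption)
        if age <= window_days:
            entry["count"] += 1
    return summary


# Illustrative events only
events = [
    ("product_login", date(2024, 6, 28)),
    ("product_login", date(2024, 6, 10)),
    ("product_login", date(2024, 4, 1)),
    ("email_reply", date(2024, 5, 1)),
]
summary = summarize_activity(events, today=date(2024, 6, 30))
print(summary)
```

Keeping the two measures separate distinguishes a contact who logs in often from one who logged in once yesterday.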

### Relationship Signals

| Signal | Interpretation |
|--------|---------------|
| No activity in 30+ days | Relationship cooling; a gentle check-in is appropriate |
| No activity in 90+ days | Dormant; may need re-engagement from a different angle |
| Consistent activity across multiple channels | Likely champion or highly engaged user; high-value contact |
| Activity spike after dormancy | Something changed; investigate why |
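
The relationship signals above can be sketched as a single check over a contact's activity history. The 30-day and 90-day thresholds come from the table. The definitions of "spike" (3+ recent events after a 90-day gap) and "consistent" (activity in each of the last three 30-day periods, on 2+ channels) are assumptions, and `relationship_signal` is a hypothetical name.

```python
from datetime import date, timedelta

COOLING_DAYS = 30  # from the table
DORMANT_DAYS = 90  # from the table
SPIKE_EVENTS = 3   # assumption: recent events needed to count as a spike
MIN_CHANNELS = 2   # assumption: channels needed to count as "multiple"


def relationship_signal(events, today):
    """Hypothetical helper: events is a list of (date, channel) pairs."""
    if not events:
        return "no history"
    ages = sorted((today - day).days for day, _ in events)

    # Check the longer gap first, since 90+ days also satisfies 30+ days
    if ages[0] >= DORMANT_DAYS:
        return "dormant"
    if ages[0] >= COOLING_DAYS:
        return "cooling"

    # Spike: several recent events preceded by a dormant-length gap
    recent = [a for a in ages if a < COOLING_DAYS]
    older = [a for a in ages if a >= COOLING_DAYS]
    if older and len(recent) >= SPIKE_EVENTS and older[0] - recent[-1] >= DORMANT_DAYS:
        return "spike after dormancy"

    # Consistent: activity in each 30-day period of the last 90 days, on 2+ channels
    periods = {a // COOLING_DAYS for a in ages if a < DORMANT_DAYS}
    channels = {ch for day, ch in events if (today - day).days < DORMANT_DAYS}
    if periods == {0, 1, 2} and len(channels) >= MIN_CHANNELS:
        return "highly engaged"
    return "active"


# Illustrative history: three recent events after a long silence
today = date(2024, 6, 30)
history = [(today - timedelta(days=d), "product") for d in (1, 3, 5, 150)]
print(relationship_signal(history, today))  # spike after dormancy
```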

### Job / Professional Signals

| Signal | Interpretation |
|--------|---------------|
| Recent job change (new company) | Warm intro opportunity at the new company; your relationship with the old one may shift |
| Promotion at same company | Growing influence; the relationship becomes more valuable |
| Title change to decision-maker role | More say in decisions; adjust the relationship strategy to match |
| Company expansion (new hires on their team) | Budget may be available; expansion opportunity |
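
One way to surface these signals is to compare two snapshots of a contact's role. This is a rough sketch, assuming a hypothetical `Role` record with a numeric seniority `level` and a `team_size`. The decision-maker keyword list and the sample roles are also assumptions.

```python
from dataclasses import dataclass


@dataclass(frozen=True)
class Role:
    """Hypothetical snapshot of a contact's role."""
    company: str
    title: str
    level: int      # assumption: higher means more senior
    team_size: int


# Assumption: title words that suggest decision-making authority
DECISION_MAKER_WORDS = {"vp", "director", "head", "chief"}


def is_decision_maker(title):
    words = title.lower().replace(",", " ").split()
    return bool(DECISION_MAKER_WORDS.intersection(words))


def job_signals(before, after):
    signals = []
    if after.company != before.company:
        signals.append("job change")
    else:
        # Level and team size are only compared within the same company
        if after.level > before.level:
            signals.append("promotion")
        if after.team_size > before.team_size:
            signals.append("team expansion")
    if is_decision_maker(after.title) and not is_decision_maker(before.title):
        signals.append("decision-maker role")
    return signals


# Illustrative roles only
old = Role("ExampleCo", "Engineering Manager", level=4, team_size=8)
new = Role("ExampleCo", "Director, Engineering", level=5, team_size=8)
print(job_signals(old, new))  # ['promotion', 'decision-maker role']
```

The function returns a list because a single role change can trigger several signals at once.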

## Spark Persona Classification

- *Champion*: uses the product daily and advocates for it internally
- *Economic Buyer*: holds budget authority but may not use the product directly
- *Technical Evaluator*: assesses fit and integration, and influences technical decisions
- *End User*: primary product user who influences renewal through NPS and feedback
- *Gatekeeper*: controls access to other stakeholders, so approach with care

## Conversation Starters

A strong starter references something specific, shows you did your homework, invites a conversation without forcing one, and connects to value.

- "I saw your question in the community about [topic] — we just released a feature that addresses exactly that. Would it be useful to walk through it?"
- "Your team's usage of [feature] jumped last month — curious if you're running into [common blocker] at that stage."
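
The bracketed placeholders in these starters have to be filled from real contact signals. This is a minimal sketch of that step, assuming the values have already been gathered; `fill_starter` and the sample topic are hypothetical.

```python
import re

PLACEHOLDER = re.compile(r"\[([^\]]+)\]")


def fill_starter(template, values):
    """Hypothetical helper: fill every [placeholder] or raise an error."""
    missing = [name for name in PLACEHOLDER.findall(template) if name not in values]
    if missing:
        # Refuse to return a message with raw brackets left in it
        raise ValueError(f"missing values for: {', '.join(missing)}")
    return PLACEHOLDER.sub(lambda m: values[m.group(1)], template)


template = "I saw your question in the community about [topic]."
# "webhooks" is an illustrative value only
print(fill_starter(template, {"topic": "webhooks"}))
```

Failing on a missing value keeps a generic, half-filled starter from being sent.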
