---
name: manager-report
description: "Help a sales manager see how their team uses Common Room — a weekly or monthly team snapshot, 1:1 prep for one rep, coaching flags (inactive, researching but not sending, task backlog), which plays the team worked, and trends — and turn any list in the report into a segment. Also serves admins reporting across teams. Use for 'how's my team doing', rep activity, adoption and play activity. For pipeline, meetings or revenue tied to that activity, use roi-attribution."
---

# Manager Report

Answers come from `commonroom_query_analytics`, which totals on the server: one call returns a small table. Never page through action rows to count things yourself.

Don't score, rank or compare named reps. Team totals are fine, and so are per-rep raw counts listed in alphabetical order, not sorted by a metric.

## 1. Find "my team" (once per conversation)

1. `commonroom_list_objects` objectType `Me` → the caller's `id` and `personas`.
2. Teams they manage: objectType `Persona`, filter `{"type":"and","clauses":[{"type":"stringFilter","field":"managedBy","params":{"op":"eq","value":"<Me.id>"}}]}`. Pass those ids as `filters.personaIds`; sub-teams are included.
3. None returned → they manage no team in Common Room. Fall back to the team in `Me.personas` only if they say it's theirs; otherwise ask which team.
4. Managers can query only the teams they manage and their sub-teams; anything else is denied. Say so plainly if a request fails that way. Admins and owners can query any team; for the whole workspace, list Personas (no filter, limit 1000) and pass the id of every Persona whose `parentId` is null.
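
A minimal sketch of steps 2 and 4, showing how the filter and the whole-workspace id list could be built. The filter shape comes from step 2; the helper names, the sample ids and the plain-dict Persona rows are assumptions.

```python
def managed_by_filter(me_id: str) -> dict:
    """Hypothetical helper: filter for Personas managed by the caller."""
    clause = {
        "type": "stringFilter",
        "field": "managedBy",
        "params": {"op": "eq", "value": me_id},
    }
    return {"type": "and", "clauses": [clause]}


def workspace_persona_ids(personas: list[dict]) -> list[str]:
    """Hypothetical helper: top-level teams only, since sub-teams are included."""
    return [p["id"] for p in personas if p.get("parentId") is None]


# Made-up rows; assumes each Persona exposes `id` and `parentId`.
personas = [
    {"id": "sales", "parentId": None},
    {"id": "sales-east", "parentId": "sales"},
    {"id": "cs", "parentId": None},
]
print(workspace_persona_ids(personas))  # ['sales', 'cs']
```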

Other names:
- A team by name → list Personas and match, allowing abbreviations ("BDR" → "Business Development Representative").
- A rep by name → `groupBy: ["rep"]` on the team and read `repId`.
- A play by name → objectType `Segment`, `stringFilter` on `segmentName` `like`; near-duplicates are common, so ask or say which you used.

## 2. Time

Pass `time.timeZone` (the user's zone). "This week" / "last month" → `start`/`end` with the zone's offset at each edge, end exclusive. The offset can differ between the two edges across a daylight-saving change. Rolling windows → `range` (`P7D`, `P30D`). A window can span at most one year. Managers think in weeks: default to the last full week, Monday to Monday, unless asked otherwise.
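
A minimal sketch of the default window, using a week that crosses a daylight-saving change so the two offsets differ. The function name is hypothetical; it assumes `start` and `end` sit beside `timeZone` in `time` and accept ISO 8601 timestamps.

```python
from datetime import date, datetime, time, timedelta
from zoneinfo import ZoneInfo


def last_full_week(today: date, zone_name: str) -> dict:
    """Hypothetical helper: Monday to Monday, end exclusive."""
    zone = ZoneInfo(zone_name)
    end_day = today - timedelta(days=today.weekday())  # most recent Monday
    start_day = end_day - timedelta(days=7)
    # Attach the zone to each edge separately so each gets its own offset.
    start = datetime.combine(start_day, time.min, tzinfo=zone)
    end = datetime.combine(end_day, time.min, tzinfo=zone)
    # Assumed shape of the `time` argument.
    return {"timeZone": zone_name, "start": start.isoformat(), "end": end.isoformat()}


window = last_full_week(date(2025, 3, 12), "America/New_York")
print(window["start"])  # 2025-03-03T00:00:00-05:00
print(window["end"])    # 2025-03-10T00:00:00-04:00
```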

## 3. Manager questions

**Team snapshot** — "how's my team doing?"
1. Context: `actions` by `["rep","week"]` over the last 8 weeks including the current partial week. This shows who is new, dormant, bursty or collapsing. Read it before flagging anyone.
2. Per rep: `contactsResearched`, `recordsActioned`, `tasksMarkedDone`, `tasksDisqualified` by `["rep"]`. Lists every rep with `lastActiveAt` (latest page view) and `lastActionedAt` (latest action), both not limited to the window.
3. Sequence sends per rep: `records` by `["rep"]`, `filters.repMetrics: ["recordsAddedToSep"]`, `sepDestinations` = the sequence destinations (see **Sends**). These are distinct contacts, so they're lower than an `actions` count.
4. Open tasks: `tasksOpen` by `["rep"]`, `time.asOf` today and again a week ago, for the change.
5. Repeat steps 2–3 for the previous period, for the change column.

Show one table, reps in alphabetical order: rep · researched · actioned · sent to sequence · tasks done · disqualified · open tasks (change) · change vs last period · last action. Then two or three sentences about the team.
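
A minimal sketch of assembling a few of those columns, assuming each call has been reduced to a `{rep: value}` dict. The helper name and numbers are made up, and basing the change column on records actioned is an assumption.

```python
def snapshot_rows(reps, actioned, actioned_before, open_now, open_before):
    """Hypothetical helper: alphabetical rows, a missing rep counts as 0."""
    rows = []
    for rep in sorted(reps, key=str.casefold):  # by name, never by a metric
        now, tasks = actioned.get(rep, 0), open_now.get(rep, 0)
        rows.append({
            "rep": rep,
            "actioned": now,
            "change": now - actioned_before.get(rep, 0),  # assumed basis
            "open": tasks,
            "open_change": tasks - open_before.get(rep, 0),
        })
    return rows


rows = snapshot_rows(
    ["Sam", "Alex"],
    actioned={"Sam": 12},
    actioned_before={"Sam": 15, "Alex": 4},
    open_now={"Sam": 30, "Alex": 10},
    open_before={"Sam": 25, "Alex": 10},
)
print([(r["rep"], r["change"]) for r in rows])  # [('Alex', -4), ('Sam', -3)]
```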

**Coaching flags** — 1:1 prep only (name the number; compare the rep only with their own earlier weeks, never with other reps or the team):
- New or returning: no actions in the 8-week context before the last two weeks. The context can't tell a new rep from one back after a long gap, so say "new or returning"; don't flag them for low numbers.
- Dormant: no action for 90+ days (`lastActionedAt`). May have left the team; suggest checking.
- Active but not acting: page views in the window, 0 on every metric.
- Big drop: under half their own average of the previous 4 weeks, not just under last week.
- Researching but not sending: sequence sends under a quarter of their own `contactsResearched`.
- Disqualifying a lot: `tasksDisqualified` more than half of `tasksMarkedDone`.
- Backlog growing: `tasksOpen` up week over week while their tasks done fall. Open-task totals are often whole segments assigned automatically, so the change matters, not the size.
- Outlier: a value over 10× the rep's own weekly average usually means bulk or automated activity. Say "verify before reading as performance".

These are prompts for a conversation, not verdicts; say so once.
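
One way the thresholds above could be applied to a single rep. The class, its fields and the sample numbers are hypothetical. It assumes the report covers the last full week, that the drop and outlier checks use weekly `actions`, and that "new or returning" needs some activity in the last two weeks.

```python
from dataclasses import dataclass
from statistics import mean


@dataclass
class RepNumbers:
    """Hypothetical container for one rep's own numbers."""
    weekly_actions: list[int]  # 8 weeks, oldest first; last is the partial week
    days_since_action: int     # derived from lastActionedAt
    viewed_pages: bool         # any page view in the window
    researched: int
    actioned: int
    sent: int
    done: int
    done_before: int
    disqualified: int
    open_now: int
    open_before: int


def coaching_flags(r: RepNumbers) -> list[str]:
    weeks = r.weekly_actions
    current, earlier = weeks[-2], weeks[:-2]  # assumed: last full week is reported
    flags = []
    if r.days_since_action >= 90:
        flags.append(f"dormant: {r.days_since_action} days since last action")
    if sum(earlier) == 0 and sum(weeks[-2:]) > 0:
        flags.append("new or returning")
    else:
        # Low-number flags are skipped for new or returning reps.
        totals = (r.researched, r.actioned, r.sent, r.done, r.disqualified)
        if r.viewed_pages and not any(totals):
            flags.append("active but not acting: 0 on every metric")
        recent = mean(earlier[-4:])
        if current < recent / 2:
            flags.append(f"big drop: {current} vs own 4-week average {recent:.1f}")
        if r.sent < r.researched / 4:
            flags.append(f"researching but not sending: {r.sent} of {r.researched}")
    if r.disqualified > r.done / 2:
        flags.append(f"disqualifying a lot: {r.disqualified} vs {r.done} done")
    if r.open_now > r.open_before and r.done < r.done_before:
        flags.append(f"backlog growing: +{r.open_now - r.open_before} open tasks")
    baseline = mean(earlier)  # excludes the week being tested
    if baseline > 0 and current > 10 * baseline:
        flags.append(f"outlier: {current}, verify before reading as performance")
    return flags


rep = RepNumbers([20, 22, 18, 20, 24, 16, 6, 2], 1, True, 40, 6, 5, 8, 12, 2, 130, 120)
for flag in coaching_flags(rep):
    print(flag)
# big drop: 6 vs own 4-week average 19.5
# researching but not sending: 5 of 40
# backlog growing: +10 open tasks
```

The outlier baseline leaves out the week being tested: one value among eight can never exceed 8× an average that includes it, so the 10× check would otherwise never fire.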

**1:1 prep** — one rep:
1. Reuse their rows from the team snapshot if you have it; otherwise run snapshot steps 1–5 with `memberIds: [rep]`.
2. Trend: `records` by `["week","repMetric"]` with `repMetrics: ["contactsResearched","tasksMarkedDone"]` over the last 8 weeks, and sequence sends separately: `records` by `["week"]` with `repMetrics: ["recordsAddedToSep"]` and `sepDestinations` = the sequence destinations (see **Sends**). Fill missing weeks with 0 and list them oldest first.
3. What they worked: `records` by `["segment"]` with `repMetrics: ["recordsActioned"]` over the last 4 weeks.
4. Five recent actions (see **Drill-down**), with names and titles.

Output: their numbers beside their previous period, the trend in one line, top plays, the recent actions, the coaching flags that apply, and 2–3 talking points drawn from the numbers.
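
The gap-filling in step 2 can be sketched as follows. The helper name and counts are made up, and the helper takes its counts keyed by each week's Monday as an ISO date.

```python
from datetime import date, timedelta


def fill_weeks(counts: dict[str, int], last_monday: date, n: int = 8):
    """Hypothetical helper: n weeks, oldest first, missing weeks as 0."""
    mondays = [last_monday - timedelta(weeks=i) for i in range(n - 1, -1, -1)]
    # This helper's key format: YYYY-MM-DD of each week's Monday.
    return [(m.isoformat(), counts.get(m.isoformat(), 0)) for m in mondays]


trend = fill_weeks({"2025-03-10": 7, "2025-02-24": 3}, date(2025, 3, 10), n=4)
print([count for _, count in trend])  # [0, 3, 0, 7]
```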

**Which plays my team worked**: `records` by `["segment"]` with `repMetrics: ["recordsActioned"]` (or sequence sends per **Sends**), sort desc, limit 10; then `records` by `["segment","rep"]` with `segmentIds` for the top 3. Null segment = work outside any play.
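
A small sketch of picking `segmentIds` for the second call. The null segment has no id to pass, so it is dropped first. The helper name and the values are made up; the helper takes (segment id, record count) pairs.

```python
def top_play_ids(rows: list[tuple], n: int = 3) -> list[str]:
    """Hypothetical helper: busiest plays, skipping work outside any play."""
    plays = [r for r in rows if r[0] is not None]
    plays.sort(key=lambda r: r[1], reverse=True)
    return [r[0] for r in plays[:n]]


play_rows = [
    (None, 90),
    ("s1", 40),
    ("s2", 55),
    ("s3", 5),
    ("s4", 12),
]
print(top_play_ids(play_rows))  # ['s2', 's1', 's4']
```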

**Trend**: `records` by `["week"]` or `["month"]`, plus `["rep"]` or `["repMetric"]`, with `filters.repMetrics`. One call, not one per period.

**Adoption** ("how many of my reps use it"): `repsActive`, `repCount`, `groupBy: []`, per team. There is no per-rep grouping; for one rep use `memberIds`.

## 4. Metric reference

| Metric | Counts | Groupings |
| --- | --- | --- |
| `contactsResearched` | Contacts the rep viewed, opened profiles of, copied email/phone of, emailed | `rep`, `team`, `segment`, pairs |
| `recordsActioned` | Records the rep messaged, sent somewhere, changed segment status on, completed a task for | same |
| `tasksMarkedDone` / `tasksDisqualified` | Segment tasks the rep completed / disqualified | same |
| `tasksOpen` / `tasksAssigned` | Tasks assigned now (latest daily snapshot) | `rep`, `team`; `time.asOf` |
| `recordsAddedToSep` | Contacts sent to each destination, success or not | must include `sepDestination` |
| `repsActive`, `repCount` | Reps with any action or page view / reps covered | `[]` (`repCount` also `team`) |
| `actions`, `records` | Action count / distinct records, filtered by `repMetrics` | any of rep, team, segment, sepDestination, repMetric, actionType, recordType, month, week |

`filters.repMetrics` and `sepDestinations` work only with `actions`/`records`; passing them with another metric errors with "applies only to repAction metrics".
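
A minimal sketch that checks two of these rules before a call is sent. The helper name and team id are hypothetical; it assumes the request has top-level `metrics`, `groupBy`, `filters` and `time` keys and that `sepDestinations` sits inside `filters`.

```python
def build_query(metric: str, group_by: list[str], filters: dict, time: dict) -> dict:
    """Hypothetical helper: reject combinations described as invalid above."""
    restricted = filters.keys() & {"repMetrics", "sepDestinations"}
    if restricted and metric not in {"actions", "records"}:
        raise ValueError(f"{sorted(restricted)} need actions or records")
    if metric == "recordsAddedToSep" and "sepDestination" not in group_by:
        raise ValueError("recordsAddedToSep must be grouped by sepDestination")
    # Assumed request shape.
    return {"metrics": [metric], "groupBy": group_by, "filters": filters, "time": time}


# A weekly trend in one call.
query = build_query(
    "records",
    ["week", "repMetric"],
    {"personaIds": ["team-1"], "repMetrics": ["contactsResearched", "tasksMarkedDone"]},
    {"timeZone": "America/New_York", "range": "P30D"},
)
print(query["metrics"])  # ['records']
```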

**Sends.** A workflow often sends one contact to several destinations (an Outreach sequence plus a Salesforce export). Get the destination names in use once: `actions` by `["sepDestination"]` with `repMetrics: ["recordsAddedToSep"]`. Sequences are `addTo…Sequence`; `exportTo…` and `create…Prospect` create CRM records. Report sequence sends unless asked otherwise, and never add sequence and CRM numbers together.
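
One way to sort destination names by those patterns. The helper and the sample names are placeholders, not real destinations; anything that matches neither pattern is kept apart rather than guessed at.

```python
import re


def split_destinations(names: list[str]) -> dict[str, list[str]]:
    """Hypothetical helper: group destination names by naming pattern."""
    groups = {"sequence": [], "crm": [], "other": []}
    for name in names:
        if re.fullmatch(r"addTo.+Sequence", name):
            groups["sequence"].append(name)
        elif re.fullmatch(r"exportTo.+|create.+Prospect", name):
            groups["crm"].append(name)
        else:
            groups["other"].append(name)
    return groups


# Placeholder names; read the real ones from the sepDestination query.
groups = split_destinations(
    ["addToExampleSequence", "exportToExample", "createExampleProspect", "unknown"]
)
print(groups["sequence"])  # ['addToExampleSequence']
```

The `sequence` group is what would go into `sepDestinations` for sequence sends.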

**Reading results.** A missing rep/week/segment row means 0. `team` rows are each rep's own team, so sub-teams appear separately — roll them up if the manager thinks of one team. Team totals add per-rep values (a contact two reps worked counts twice). `records` counts a record once per rep per period, so weekly rows can sum to more than the whole window. On a 400, the message names the allowed combination; fix and retry once.
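
A toy illustration of why these totals disagree, using four made-up actions on two contacts. It mimics the counting rule described above and is not the server's implementation.

```python
# Made-up (rep, record, week) actions.
actions = [("A", "c1", 1), ("A", "c1", 2), ("A", "c2", 2), ("B", "c1", 2)]

# Distinct contacts, ignoring who worked them.
contacts = len({record for _, record, _ in actions})
# Once per rep over the whole window: c1 counts for both A and B.
window_total = len({(rep, record) for rep, record, _ in actions})
# Once per rep per week: A's c1 counts again in week 2.
weekly_sum = len(set(actions))

print(contacts, window_total, weekly_sum)  # 2 3 4
```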

## 5. Drill-down

Only when asked, or five rows for 1:1 prep: `metrics: ["actions"]`, `groupBy: ["action"]`, same filters, `limit` 25 at most (larger pages exceed the response size limit). Rows: date, rep, action type, play, destination, `status` (failed sends are included, so show it), contact email, domain, `recordId`. For names and titles, call `commonroom_list_objects` with `id` and `properties: ["fullName","title"]`; it takes one call per contact, so look up only the rows shown.
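
A minimal sketch of the drill-down request and the follow-up lookups. The helper names and ids are hypothetical, and the top-level request shape is an assumption.

```python
def drilldown_query(filters: dict, time: dict, limit: int = 25) -> dict:
    """Hypothetical helper: action rows, page size capped at 25 (assumed shape)."""
    return {
        "metrics": ["actions"],
        "groupBy": ["action"],
        "filters": filters,
        "time": time,
        "limit": min(limit, 25),
    }


def name_lookups(shown_rows: list[dict]) -> list[dict]:
    """Hypothetical helper: one lookup per distinct contact on display."""
    ids = dict.fromkeys(row["recordId"] for row in shown_rows)  # keeps order
    return [{"id": i, "properties": ["fullName", "title"]} for i in ids]


lookups = name_lookups([{"recordId": "c1"}, {"recordId": "c2"}, {"recordId": "c1"}])
print([item["id"] for item in lookups])  # ['c1', 'c2']
```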

## 6. Present

- Lead with one sentence a manager can act on ("Two of your eight reps sent nothing to sequences last week."), then the table.
- State the window, time zone and which teams are covered.
- Say what a metric counts when it matters ("sends count attempts, successful or not").
- Offer a chart for trends, as a chart or doc artifact if the client supports one.
- Activity isn't an outcome. For pipeline or meetings, hand off to roi-attribution.

## 7. Turn a list into a segment

When a drill-down gives the manager a list worth acting on — "contacts Sam researched but never sent", "records the team actioned in the Job Change play" — offer to save it as a segment.

1. Collect the `recordId`s from the drill-down rows (page with the cursor until the list is complete). Keep contacts and organizations separate; one segment holds one record type.
2. Ask before creating: check for an existing segment of that name with `commonroom_list_objects`, then show the name, record type and count.
3. Create the segment with `commonroom_create_segment` (no filter, `entityType` `contact` or `organization` to match the records, named after the report and window), then add the records with `commonroom_update_object`, up to 100 per call. Report what was added and anything rejected, with the reason.
4. Offer the next step: enrolling the segment's contacts or adding them to a call list (contact-actions).
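
The collecting and batching above can be sketched as follows. `fetch_page` stands in for the drill-down call and is hypothetical, as are the sample pages; it returns rows carrying `recordId` plus the next cursor, or `None` on the last page.

```python
def collect_ids(fetch_page) -> list[str]:
    """Hypothetical helper: page to the end, dedupe."""
    seen: dict[str, None] = {}
    cursor = None
    while True:
        rows, cursor = fetch_page(cursor)
        for row in rows:
            # A dict keeps first-seen order and drops repeated ids.
            seen[row["recordId"]] = None
        if cursor is None:
            return list(seen)


def batches(ids: list[str], size: int = 100) -> list[list[str]]:
    """Split ids into chunks of at most `size`, one per update call."""
    return [ids[i:i + size] for i in range(0, len(ids), size)]


# Made-up pages keyed by cursor.
pages = {
    None: ([{"recordId": "c1"},
            {"recordId": "c2"}], "next"),
    "next": ([{"recordId": "c1"},
              {"recordId": "c3"}], None),
}
collected = collect_ids(lambda cursor: pages[cursor])
print(collected)  # ['c1', 'c2', 'c3']
```

Deduplicating matters because a record with several actions appears in several rows, which would inflate the count shown to the manager.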
