---
name: prospect
description: "Build targeted account or contact lists using Common Room's Prospector, and save the ones that fit to Common Room and a segment. Triggers on 'find companies that match [criteria]', 'build a prospect list', 'find contacts at [type of company]', 'show me companies hiring [role]', 'save these to Common Room', 'put these in a segment', 'qualify this attendee list', 'score these domains', 'which of these leads fit our ICP', or any list-building request."
---

# Prospecting

**Company context** means what the user's company sells and who it sells to (its ICP). Load it only when a step uses it (fit, ICP or positioning), not for plain lookups. `Me.company` gives the company's name, domains and a summary; if that's empty, look the company up as an Organization, then search the web; if neither helps, ask the user once per session.
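
A minimal sketch of this fallback order, assuming each lookup (`Me.company`, the Organization lookup, the web search) is wrapped in a zero-argument callable. `load_company_context`, `sources`, `ask_user` and the `session` dict are hypothetical names, not Common Room APIs.

```python
from typing import Callable, Optional


def load_company_context(
    sources: list[Callable[[], Optional[str]]],
    ask_user: Callable[[], str],
    session: dict,
) -> str:
    """Hypothetical helper: return the first non-empty context, cached per session."""
    if "company_context" in session:
        return session["company_context"]
    # Assumed order of `sources`: Me.company, Organization lookup, web search.
    for source in sources:
        context = source()
        if context:
            break
    else:
        # Every source came back empty, so fall back to asking.
        context = ask_user()
    # Caching the answer keeps the question to once per session.
    session["company_context"] = context
    return context
```

Call it from the steps that need fit, ICP or positioning rather than up front, so plain lookups never trigger it.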

## Critical Distinction: Two Object Types

Settle which one is in play before running a query:

- **`ProspectorCompany`** — companies **not yet in Common Room**. Firmographic and technographic filters and fields only (industry, size, geography, funding, revenue, tech stack); no signals, scores or activity. Use for net-new lists, territory planning and top-of-funnel expansion.
- **`Organization`** — companies **already in the workspace**. Adds signal, score, segment, CRM and custom-field filters. Use for prioritizing warm accounts, expansion candidates and intent within existing pipeline.
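
One way to sketch this choice, assuming the request has already been reduced to a set of criterion labels. The labels, `pick_object_type` and the rule that score, segment, CRM or custom-field criteria imply `Organization` are illustrative assumptions, not catalog filter names.

```python
from typing import Optional

# Hypothetical labels for the filter families each object type covers.
PROSPECTOR_CRITERIA = {"industry", "size", "geography", "funding", "revenue", "tech_stack"}
WORKSPACE_CRITERIA = {"score", "segment", "crm", "custom_field"}


def pick_object_type(
    criteria: set[str], net_new: Optional[bool] = None
) -> tuple[Optional[str], set[str]]:
    """Return (object type, unsupported criteria); a None type means ask the user."""
    if net_new is True:
        # Report anything Prospector can't filter on instead of dropping it silently.
        return "ProspectorCompany", criteria - PROSPECTOR_CRITERIA
    if net_new is False or criteria & WORKSPACE_CRITERIA:
        return "Organization", set()
    # Scope unstated and nothing workspace-specific: the request is ambiguous.
    return None, set()
```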

When a request could mean either ("Show companies hiring AI engineers this month"), ask:
> "Are you looking for net-new companies not yet in Common Room, or filtering accounts already in your workspace?"

## Step 0: Load User Context (Me)

Fetch the `Me` object to get the user's segments. When prospecting against `Organization` records (accounts already in Common Room, or CR), filter within "My Segments" by default unless the user asks for a broader search.

## Step 1: Gather Targeting Criteria

If the user already gave criteria, proceed. Otherwise ask what they're looking for: company size, industry, job titles, region, signals such as product activity, or intent such as recent funding or job postings.

Check `commonroom_get_catalog` for the filters each object type supports.

**Lookalike search:** If the user asks to "find companies like [X]":

1. Look up the reference company in Common Room.
2. If it isn't there, find it in Prospector: query `ProspectorCompany` with `groupWebsite` `eq` the domain (exact match; `like` returns unrelated companies), requesting `description`, `employees`, `revenueRange`, `subIndustry`, `technologies` and `location`. Use web search only if that returns nothing.
3. Extract its industry, employee range, tech stack, funding stage and geography, and propose those as filter criteria.
4. Have the user confirm which criteria matter before running the search.
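
A minimal sketch of the Prospector lookup and the criteria proposal. The field names and the `eq` operator come from this skill; the function names and the mapping from fields to criteria are assumptions.

```python
# Fields to request with the lookup.
LOOKUP_FIELDS = [
    "description", "employees", "revenueRange",
    "subIndustry", "technologies", "location",
]

# Assumed mapping from proposed criteria to returned fields.
CRITERIA_FIELDS = {
    "industry": "subIndustry",
    "employee range": "employees",
    "tech stack": "technologies",
    "geography": "location",
}


def reference_query(domain: str) -> dict:
    """Build an exact-match lookup."""
    return {
        "objectType": "ProspectorCompany",
        "filter": {"type": "and", "clauses": [{
            "type": "stringFilter",
            "field": "groupWebsite",
            "params": {"op": "eq", "value": domain.strip().lower()},
        }]},
    }


def propose_criteria(record: dict) -> dict:
    """Propose only criteria the record has a value for."""
    return {
        label: record[field]
        for label, field in CRITERIA_FIELDS.items()
        if record.get(field)
    }
```

None of the requested fields maps directly to funding stage, so this sketch leaves it out rather than guessing a value.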

## Step 2: Refine

Refine each time a query (Step 3) returns. With 50 or more results, summarize them and suggest a filter to narrow by; with fewer than 5, name the criterion to relax. Apply each follow-up as a change to the current filter, not as a new search.
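
These two rules can be sketched as follows, assuming the current filter is held as a plain dict. The function names and the convention that `None` removes a criterion are hypothetical.

```python
def refine_advice(result_count: int) -> str:
    """Map a result count to the next move."""
    if result_count >= 50:
        return "narrow"
    if result_count < 5:
        return "relax"
    return "present"


def apply_follow_up(current: dict, change: dict) -> dict:
    """Merge a follow-up into the current filter, leaving other criteria intact."""
    merged = {**current, **change}
    # Assumed convention: a None value means "drop this criterion".
    return {key: value for key, value in merged.items() if value is not None}
```

For example, "only in Germany, any size" becomes `{"geography": "DE", "size": None}`, and an existing industry criterion carries over unchanged.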

## Step 3: Run the Query and Present Results

Sort by signal strength or fit score where available, not alphabetically. Show only what the query returned ("—" for missing fields), and never mix `ProspectorCompany` and `Organization` fields in one list.

**For `ProspectorCompany` (net-new) results:**

| Company | Domain | Industry | Size | Capital Raised | Revenue | Location |
|---------|--------|----------|------|---------------|---------|----------|

**For `Organization` (in CR) results:**

| Company | Industry | Size | Top Signal | Signal Date | Score | CRM Stage |
|---------|----------|------|-----------|-------------|-------|-----------|

Flag any results where data is thin or the most recent signal is older than 90 days.
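
A minimal sketch of the sorting, placeholder and flagging rules for `Organization` rows. The row keys, `present` and the threshold of three missing fields for "thin" data are assumptions; the 90-day cutoff comes from the rule above.

```python
from datetime import date

MISSING = "\u2014"  # placeholder shown for fields the query did not return
# Hypothetical keys, one per column of the Organization table.
COLUMNS = ["company", "industry", "size", "top_signal", "signal_date", "score", "crm_stage"]
THIN_THRESHOLD = 3  # assumption: three or more missing fields counts as thin


def present(rows: list[dict], today: date) -> list[tuple[str, list[str]]]:
    """Return (markdown row, flags) pairs, highest score first, unscored rows last."""
    ranked = sorted(rows, key=lambda r: (r.get("score") is None, -(r.get("score") or 0)))
    output = []
    for row in ranked:
        cells = [MISSING if row.get(c) is None else str(row[c]) for c in COLUMNS]
        flags = []
        if cells.count(MISSING) >= THIN_THRESHOLD:
            flags.append("thin data")
        signal_date = row.get("signal_date")
        if signal_date is not None and (today - signal_date).days > 90:
            flags.append("stale signal")
        output.append(("| " + " | ".join(cells) + " |", flags))
    return output
```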

## Step 3.5: Fill In Net-New Results

For `ProspectorCompany` results, request `primaryWebsite`, `employees`, `revenueRange`, `subIndustry`, `technologies`, `raised` and `location` in the query itself (defaults are only `id` and `name`), so no second call is needed.

Then run a quick web search on the top 3–5 results for recent news that Prospector doesn't cover, such as funding, product launches and leadership changes. Include findings as brief annotations next to each company.
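
A sketch of this step, assuming results are already ranked and the web search is wrapped in a hypothetical `search_news` callable. The field list comes from this step; `annotate_top` and the `news` key are illustrative names.

```python
from typing import Callable

# Request these in the query itself; the defaults are only id and name.
RESULT_FIELDS = [
    "primaryWebsite", "employees", "revenueRange", "subIndustry",
    "technologies", "raised", "location",
]


def annotate_top(
    results: list[dict], search_news: Callable[[str], str], top_n: int = 5
) -> list[dict]:
    """Attach a news note to the first top_n results; leave the rest unchanged."""
    return [
        {**result, "news": search_news(result["name"])} if index < top_n else result
        for index, result in enumerate(results)
    ]
```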

## Step 4: Offer Next Steps

Offer to save the results to Common Room and a segment (Step 5), draft outreach for the top 3–5, run a full account brief on any of them, refine the criteria, or format the list as CSV.

## Step 5: Save the List (When the Seller Asks)

Nothing is saved or segmented without the seller's approval. Show what will be written: the records, the fields and the segment.

1. **Dedupe.** Check each net-new company by domain with `commonroom_list_objects`. Mark each result as new or already in Common Room; for existing ones, show the owner and segments.
2. **Check fit.** For each new result, say whether it meets the seller's criteria and the ICP from the company context, naming the fields that decided it. Recommend save or skip.
3. **Save.** Create the approved companies and contacts with `commonroom_create_object`, passing `prospectorCompanyId` or `prospectorContactId` so name, domain, title and firmographics fill in.
4. **Segment.** Ask whether to use an existing segment or create one.
   - If the criteria map to Common Room filters, offer a segment built from those filters with `commonroom_create_segment`, so it stays current as companies start or stop matching.
   - Otherwise create a segment with no filter and add the saved records with `commonroom_update_object`, up to 100 per call.
   - For a team segment, ask which teams it's for, which owner field matches records to reps, whether to pin it to each assignee's Home, and whether to pin it to their "My segments" (the tool needs both pinning answers). Set `personaIds`, `assignment`, `addToHome` and `addToMySegments`.
5. **Report.** List which records were saved, already existed, were added to the segment, were skipped or failed.
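
The dedupe, save, no-filter segment and report steps above can be sketched as follows for companies. `exists`, `create` and `add_to_segment` are hypothetical wrappers around `commonroom_list_objects`, `commonroom_create_object` and `commonroom_update_object`; the use of `RuntimeError` for a failed create is also an assumption.

```python
from collections import Counter
from typing import Callable

SEGMENT_BATCH = 100  # maximum records per segment update call


def save_and_segment(
    results: list[dict],
    approved_domains: set[str],
    exists: Callable[[str], bool],
    create: Callable[[str], str],
    add_to_segment: Callable[[list[str]], None],
) -> Counter:
    """Save approved new companies, add them to a segment and tally the outcomes."""
    report: Counter = Counter()
    saved_ids: list[str] = []
    for result in results:
        if exists(result["primaryWebsite"]):
            report["already existed"] += 1
        elif result["primaryWebsite"] not in approved_domains:
            # Nothing is written without the seller's approval.
            report["skipped"] += 1
        else:
            try:
                # The wrapper passes this id as prospectorCompanyId.
                saved_ids.append(create(result["id"]))
                report["saved"] += 1
            except RuntimeError:  # assumed failure type for the wrapper
                report["failed"] += 1
    for start in range(0, len(saved_ids), SEGMENT_BATCH):
        batch = saved_ids[start:start + SEGMENT_BATCH]
        add_to_segment(batch)
        report["added to segment"] += len(batch)
    return report
```

One failed create doesn't stop the run, so the report can still account for every row.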

## List Mode: Qualify a List the Seller Brings

When the seller pastes or attaches emails, LinkedIn URLs or domains (event attendees, webinar registrants, inbound domains) instead of giving criteria:

1. **Read the list.** Find one identifier per row: email, LinkedIn URL or domain. Report rows without one; never guess an email or domain from a name.
2. **Split known from new.** Check each row with `commonroom_list_objects` (contacts by email, organizations by domain). Known records keep their scores, owner, segments and signals.
3. **Look up the new ones in Prospector.** Keep not-found rows, labeled.
   - Domains: query `ProspectorCompany` with `groupWebsite` `eq` the domain (exact match; `like` returns unrelated companies), requesting `description`, `employees`, `revenueRange`, `subIndustry`, `technologies`, `location` and `primaryWebsite`. Send up to 25 domains per query as an `or` group of `eq` clauses, and match results back to rows by `primaryWebsite`.
   - People: query `ProspectorContact` by `fullName` and `companyDomain` when the row has both. Prospector can't be searched by email or LinkedIn URL alone, so label those rows "not looked up".
4. **Score fit** against the ICP from the company context or the seller's criteria: Strong, Possible, Poor or Unknown, naming the one or two fields that decided it. Never score from a company name alone.
5. **Present** Strong first, with counts:
   | Name / Company | Identifier | In CR? | Fit | Why | Proposed action |
6. **Save** the approved rows with Step 5, creating each from its own email, LinkedIn URL or domain or its Prospector ID when step 3 found one, and offer to enroll the Strong-fit contacts or add them to a call list (contact-actions).
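
A minimal sketch of reading the list and ordering it for presentation, assuming each row is a list of cell strings. The regular expressions are deliberately simplified, and the preference for email over LinkedIn URL over domain, the function names and the `fit` key are assumptions.

```python
import re
from collections import Counter
from typing import Optional

# Simplified patterns, tried in an assumed order of preference.
PATTERNS = [
    ("email", re.compile(r"([\w.+-]+@[\w-]+(?:\.[\w-]+)+)")),
    ("linkedin", re.compile(
        r"(?:https?://)?(?:[\w-]+\.)?(linkedin\.com/(?:in|company)/[\w%-]+)/?", re.I)),
    ("domain", re.compile(
        r"(?:https?://)?(?:www\.)?((?:[a-z0-9-]+\.)+[a-z]{2,})/?", re.I)),
]
FIT_ORDER = ["Strong", "Possible", "Poor", "Unknown"]


def read_row(cells: list[str]) -> Optional[tuple[str, str]]:
    """Return (kind, identifier), or None so the row is reported rather than guessed."""
    for kind, pattern in PATTERNS:
        for cell in cells:
            match = pattern.fullmatch(cell.strip())
            if match:
                return kind, match.group(1).lower()
    return None


def order_by_fit(rows: list[dict]) -> tuple[list[dict], Counter]:
    """Sort Strong first and count rows per fit label."""
    ordered = sorted(rows, key=lambda row: FIT_ORDER.index(row["fit"]))
    return ordered, Counter(row["fit"] for row in rows)
```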

Large lists: work in batches of 25 and report progress.
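
A sketch of batching the domain lookups, with each batch sent as an `or` group of `eq` clauses and matched back by `primaryWebsite`. The `run_query` wrapper, the function names and the normalization rule are assumptions.

```python
import re
from typing import Callable, Optional

BATCH_SIZE = 25


def normalize(value: str) -> str:
    """Assumed rule: drop scheme, leading www. and any path so both sides compare."""
    host = re.sub(r"^(?:https?://)?(?:www\.)?", "", value.strip().lower())
    return host.split("/")[0]


def look_up_domains(
    domains: list[str], run_query: Callable[[dict], list[dict]]
) -> dict[str, Optional[dict]]:
    """Map each input domain to its record, or None when it was not found."""
    matches: dict[str, Optional[dict]] = {}
    for start in range(0, len(domains), BATCH_SIZE):
        batch = domains[start:start + BATCH_SIZE]
        # One exact-match clause per domain.
        query = {"type": "or", "clauses": [
            {
                "type": "stringFilter",
                "field": "groupWebsite",
                "params": {"op": "eq", "value": normalize(d)},
            }
            for d in batch
        ]}
        by_site = {
            normalize(record["primaryWebsite"]): record
            for record in run_query(query)
            if record.get("primaryWebsite")
        }
        for domain in batch:
            matches[domain] = by_site.get(normalize(domain))
        print(f"Looked up {start + len(batch)} of {len(domains)}")
    return matches
```

Keeping `None` entries means not-found rows stay in the output and can be labeled.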

## Reference Files

- **`references/prospect-guide.md`** — filter types, signal-based sorting, object type distinctions, and list-building strategies
