# Common Room Prospector — Usage Guide

## The Two Object Types (Critical)

Never conflate these two types: they expose different fields and support different filters.

| | `ProspectorCompany` (Net-New) | `Organization` (Already in Common Room) |
|---|---|---|
| **Source** | Common Room's external data graph | Common Room workspace (full profile + signal history) |
| **Available fields** | Company name, domain, size, industry, capital raised, revenue, location | Everything: signals, scores, CRM data, RoomieAI, community activity |
| **Available filters** | Firmographic and technographic only | All firmographic filters, plus signal-based, score-based, segment-based, and CRM filters |
| **Use for** | Territory planning, top-of-funnel list building | Prioritizing warm accounts, expansion candidates, intent signals |
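
One way to keep the two filter sets apart is to check a request against the **Available filters** row before querying. This is a minimal sketch, not a Common Room API: the category labels, `ALLOWED_FILTERS`, and `unsupported_filters` are hypothetical. `Organization` adds signal, score, segment, CRM and custom-field filters to the firmographic and technographic ones, so `technographic` is listed for both types.

```python
from typing import Iterable, List

# Hypothetical category labels for each type's available filters.
ALLOWED_FILTERS = {
    "ProspectorCompany": {"firmographic", "technographic"},
    "Organization": {"firmographic", "technographic", "signal", "score", "segment", "crm", "custom_field"},
}


def unsupported_filters(object_type: str, categories: Iterable[str]) -> List[str]:
    """Hypothetical helper: return the requested categories this type cannot filter on."""
    return sorted(set(categories) - ALLOWED_FILTERS[object_type])


# ProspectorCompany has firmographic and technographic filters only, so signal is flagged.
print(unsupported_filters("ProspectorCompany", ["firmographic", "signal"]))  # ['signal']
```

A non-empty result suggests either dropping those filters or switching object type.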

## Deciding Which Object Type to Use

| User says... | Likely object type |
|-------------|-------------------|
| "Which of my accounts are showing buying signals?" | `Organization` |
| "Find fintech companies in London I haven't talked to" | `ProspectorCompany` |
| "Find new companies matching our ICP" | `ProspectorCompany` |
| "Show accounts that haven't engaged in 90 days" | `Organization` |
| An ambiguous request that could apply to both | Ask: "Are you looking for net-new companies, or filtering accounts already in your workspace?" |
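
The decision table can be sketched as a simple router. Keyword matching is a stand-in chosen for illustration, and the cue lists and `route_request` are hypothetical; the point is that a request matching both types, or neither, gets the clarifying question rather than a guess.

```python
# Hypothetical cue phrases, drawn from the example requests and the clarifying question.
NET_NEW_CUES = ("haven't talked to", "new companies", "net-new")
EXISTING_CUES = ("my accounts", "buying signals", "haven't engaged")

CLARIFY = (
    "Are you looking for net-new companies, "
    "or filtering accounts already in your workspace?"
)


def route_request(text: str) -> str:
    """Hypothetical helper: return an object type, or the clarifying question."""
    lowered = text.lower()
    net_new = any(cue in lowered for cue in NET_NEW_CUES)
    existing = any(cue in lowered for cue in EXISTING_CUES)
    if net_new == existing:  # both matched or neither matched: ambiguous
        return CLARIFY
    return "ProspectorCompany" if net_new else "Organization"


print(route_request("Find new companies matching our ICP"))  # ProspectorCompany
```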

## Iterative Refinement

- Start with the user's initial criteria
- For large result sets (50+), return the count first: "I found 500 results. Want to narrow by size or tech stack?"
- Treat follow-up refinements as adjustments to the existing filters, not as a fresh search
- Suggest relaxing the criteria if there are fewer than 5 results
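
The refinement loop can be sketched as follows. The 50 and 5 thresholds come from the list; `SearchSession`, `follow_up_prompt`, the filter keys, and the wording of the small-result prompt are hypothetical and do not reflect a Common Room API.

```python
from dataclasses import dataclass, field
from typing import Dict, Optional

LARGE_RESULT = 50  # at or above this, return the count first
SMALL_RESULT = 5   # below this, suggest relaxing


@dataclass
class SearchSession:
    """Hypothetical holder for the filters accumulated across turns."""

    filters: Dict[str, str] = field(default_factory=dict)

    def refine(self, **changes: Optional[str]) -> None:
        """Adjust the current filters in place; a value of None removes a filter."""
        for key, value in changes.items():
            if value is None:
                self.filters.pop(key, None)
            else:
                self.filters[key] = value


def follow_up_prompt(count: int) -> Optional[str]:
    """Hypothetical helper: return a prompt, or None if none is needed."""
    if count >= LARGE_RESULT:
        return f"I found {count} results. Want to narrow by size or tech stack?"
    if count < SMALL_RESULT:
        return f"I found only {count}. Want to relax one criterion?"  # assumed wording
    return None


# Filter keys and values are hypothetical.
session = SearchSession({"industry": "fintech", "location": "London"})
session.refine(size="50-200")  # keeps industry and location, adds size
print(session.filters)
# {'industry': 'fintech', 'location': 'London', 'size': '50-200'}
```

Keeping the filters on a session object means a follow-up such as "only mid-size ones" narrows the current search instead of discarding the original criteria.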

## Common Pitfalls

- **Conflating object types**: Never mix `ProspectorCompany` and `Organization` results in the same list.
- **Not scoping to "My Segments"**: When querying `Organization` records, scope to the user's segments by default.
- **Over-filtering**: If a search returns fewer than 5 results, suggest relaxing one criterion.
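
The first two pitfalls lend themselves to simple guards. This is a minimal sketch, assuming queries and results are plain dictionaries; `build_query`, `ensure_single_type`, the `object_type` and `segments` keys, and the segment name are hypothetical.

```python
from typing import Any, Dict, List


def build_query(
    object_type: str, filters: Dict[str, Any], user_segments: List[str]
) -> Dict[str, Any]:
    """Hypothetical helper: scope Organization queries to the user's segments by default."""
    scoped = dict(filters)  # copy so the caller's filters are left unchanged
    if object_type == "Organization":
        # setdefault keeps an explicit segment choice if the user made one.
        scoped.setdefault("segments", list(user_segments))
    return {"object_type": object_type, "filters": scoped}


def ensure_single_type(results: List[Dict[str, Any]]) -> List[Dict[str, Any]]:
    """Hypothetical helper: raise if a result list mixes object types."""
    types = {record["object_type"] for record in results}
    if len(types) > 1:
        raise ValueError(f"Mixed object types in one list: {sorted(types)}")
    return results


# "EMEA Enterprise" is a hypothetical segment name.
query = build_query("Organization", {"industry": "fintech"}, ["EMEA Enterprise"])
print(query["filters"])
# {'industry': 'fintech', 'segments': ['EMEA Enterprise']}
```

`ProspectorCompany` queries are left unscoped because they support only firmographic and technographic filters.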
