---
name: roi-attribution
description: "Tie Common Room rep activity to Salesforce outcomes (opportunities, pipeline, closed won). Agrees the customer's definitions first (stages, opp types, amount, match rule, timing), then counts outcomes and attributes them to rep actions where the data allows, and can save the attributed accounts as a segment. Use for ROI, attribution, 'did Common Room source or influence this pipeline', play or rep impact on deals, and QBR/EBR value reports. For activity-only questions use manager-report."
---

# ROI and Attribution

Every customer defines "pipeline", "won" and "touched by Common Room" differently. The definitions are the deliverable: agree them before computing, and repeat them with every number.

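Tools: `commonroom_get_catalog`, `commonroom_list_objects` (CRM records), `commonroom_query_analytics` (rep actions), `commonroom_list_action_logs` (per-contact workflow history; only where contact actions are enabled), `commonroom_create_segment` and `commonroom_update_object` (saving a segment, Step 6). The steps often drop the `commonroom_` prefix.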

## What can be answered

| Question shape | Path | Result |
| --- | --- | --- |
| Outcome counts and amounts (won, created, by month/type/stage) | Step 3 | Exact |
| One rep / one segment / one month of actions → which accounts opened opps? | Step 4, path A | Account-level attribution |
| ≤ 10 named opps → was Common Room on them first? | Step 4, path B | Contact-level, workflow actions only, needs action logs enabled |
| "How much of all our pipeline/won did Common Room source?" | Step 4, path C | Outcomes + activity trend, labelled correlation |

Rep action rows can't be filtered by account, contact or domain, so whole-funnel attribution isn't possible yet. Say so up front when the question needs it, and offer the closest path above. Never estimate attribution from a sample and present it as a total.

## Step 0 — Basics for every analytics call

- `filters` needs `personaIds` or `memberIds`. Whole workspace: `list_objects` objectType `Persona`, every id with null `parentId`. Team names may be abbreviated ("BDR", "AE").
- Windows: at most one year; `start`/`end` with the user's offset (`2026-09-01T00:00:00-04:00`) and `timeZone`.
- There are two call shapes; mixing them errors with "applies only to repAction metrics".
  - Per-rep counts: `metrics: ["recordsAddedToSep"]` (etc.), no `repMetrics`/`sepDestinations` filters.
  - Action counts and rows: `metrics: ["actions"]` or `["records"]` with `filters.repMetrics` (values: `contactsResearched`, `recordsActioned`, `recordsAddedToSep`, `tasksMarkedDone`, `tasksDisqualified`) and optionally `sepDestinations`.
- To list the destination names in use, query `actions` grouped by `["sepDestination"]` with `repMetrics: ["recordsAddedToSep"]`. Sequences are named `addTo…Sequence`; `exportTo…` and `create…Prospect` are CRM/record creation, often sent alongside the sequence, so count sequences only unless the user says otherwise.
- A play is a segment: `list_objects` objectType `Segment`, `stringFilter` on `segmentName` `like`. Near-duplicate names are common: ask, or state which one you used.
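
The filter and call-shape rules can be checked before a call is sent. A minimal sketch; `check_call` and `is_sequence` are hypothetical helpers, not Common Room tools.

```python
import re

REP_METRICS = {"contactsResearched", "recordsActioned", "recordsAddedToSep",
               "tasksMarkedDone", "tasksDisqualified"}


def check_call(call):
    """Hypothetical helper: list the Step 0 filter problems in an analytics payload."""
    problems = []
    filters = call.get("filters", {})
    if not (filters.get("personaIds") or filters.get("memberIds")):
        problems.append("needs personaIds or memberIds")

    if set(call["metrics"]) <= {"actions", "records"}:
        # Action counts and rows: repMetrics must hold known values.
        chosen = set(filters.get("repMetrics", []))
        if not chosen or not chosen <= REP_METRICS:
            problems.append("needs valid repMetrics")
    elif "repMetrics" in filters or "sepDestinations" in filters:
        # Per-rep counts must not carry action-only filters.
        problems.append("mixes the two call shapes")
    return problems


def is_sequence(destination):
    """Hypothetical helper: True only for names shaped like addTo...Sequence."""
    return re.fullmatch(r"addTo.+Sequence", destination) is not None
```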

## Step 1 — Find the outcome data

1. Call `commonroom_get_catalog`. The response is large; extract only the `objectTypeId` (`cot_…`) of the Opportunity object ("CRM Opportunity records"), the Account object ("CRM Account records") and any "Opportunity Contact Role" junction. Event/Task objects, if present, are meeting candidates. No Opportunity object → stop: Salesforce opportunities aren't mapped.
2. Call `list_objects` with objectType `CustomField`, filter `entityType` eq `<cot_id>`, properties `["id","name"]`, once for the Opportunity and once for the Account. On the Opportunity, find stage, amount, type / record type, created date and close date; on the Account, the domain/website field. No created-date field → "sourced" timing can't be checked; say so.

Field ids go in `properties` as `cf_…`; values come back under `customFields.cf_…`.
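
A sketch of reading the field values back. `read_fields` and the role names are hypothetical.

```python
def read_fields(record, field_ids):
    """Hypothetical helper: map role names to values under customFields."""
    values = record.get("customFields", {})
    # A field missing from the record comes back as None.
    return {role: values.get(cf_id) for role, cf_id in field_ids.items()}
```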

## Step 2 — Show real values, propose a definition, confirm

1. Filter to the opp type the user means first (in most workspaces, most opps are renewals). Read stage values from a small list: properties `[stage]`, `limit` 50, created in the last 6 months. Then surface the rest with `stringListFilter none [stages seen so far]` until it returns nothing, and repeat once for an older window, because stage names drift ("7 - Closed Won" → "Closed Won").
2. Confirm candidate values with counts: same filter + `stringListFilter any [value]`, properties `["recordCount"]`, `limit` 1; read `total`.
3. If the question is window-wide (a quarter or more, many reps), size the actions now (Step 4) so you don't ask the user to confirm timing rules that can't be applied.
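
The stage discovery in item 1 is an exclude-and-repeat loop. A minimal sketch, where `fetch_stages` is a hypothetical stand-in for the `list_objects` call with `stringListFilter none`, and the sample data (with its page size of 2) is invented for illustration.

```python
def discover_stages(fetch_stages, windows):
    """Hypothetical helper: collect every stage name, in first-seen order."""
    seen = []
    for window in windows:  # e.g. the last 6 months, then an older window
        while True:
            batch = fetch_stages(window, exclude=list(seen))
            # dict.fromkeys drops duplicates while keeping order.
            new = [s for s in dict.fromkeys(batch) if s not in seen]
            if not new:
                break  # nothing left in this window
            seen.extend(new)
    return seen


# Invented sample data standing in for list_objects results.
SAMPLE = {
    "recent": ["Discovery", "Closed Won", "Discovery", "Negotiation"],
    "older": ["7 - Closed Won", "Discovery"],
}


def fake_fetch(window, exclude, limit=2):
    """Hypothetical stub: first `limit` stages not in the exclude list."""
    return [s for s in SAMPLE[window] if s not in exclude][:limit]


stages = discover_stages(fake_fetch, ["recent", "older"])
```

The older window is what surfaces "7 - Closed Won", which has to land in `won_stages` next to "Closed Won".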

Propose in one message and ask the user to confirm or edit:

```yaml
definition: <customer> v1
outcome_object: Opportunity (cot_…)
fields: { created: cf_…, close: cf_…, amount: cf_…, stage: cf_…, type: cf_… }
opp_types: [New Business]
pipeline_stages: [...]
won_stages: [...]            # every naming variant
excluded: { name_contains: ["test"] }
match: Account domain (cf_…) = action's company domain, else contact email domain
sourced_actions: recordsAddedToSep to [sequence destinations]   # and/or tasksMarkedDone
influenced_actions: [contactsResearched, recordsActioned]
timing: { sourced: first sourced action before opp created, within 90 days;
          influenced: any action before close }
```

Keep the confirmed definition as text the user can paste into a later session. Every answer starts with `Definition: <name>` plus any per-question overrides.
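
One way to apply an override without changing the agreed definition, as a sketch: `apply_overrides` is a hypothetical helper and the `(overrides: …)` suffix format is an assumption.

```python
def apply_overrides(definition, overrides):
    """Hypothetical helper: return (effective definition, header line)."""
    effective = {**definition, **overrides}  # shallow copy; original untouched
    header = f"Definition: {definition['definition']}"
    if overrides:
        # Assumption: overrides are shown as key=value pairs in parentheses.
        pairs = "; ".join(f"{key}={value}" for key, value in overrides.items())
        header += f" (overrides: {pairs})"
    return effective, header
```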

## Step 3 — Outcome numbers

- Bucket ≤ 100 opps: one call with properties `[stage, amount, created, close, "recordCount"]`, `limit` 100; count and sum yourself.
- Larger buckets: `recordCount` with `limit` 1 per bucket (month × stage group × type); amounts by paging only the amount field.
- CRM date filters: `between`/`after`/`before` with ISO dates; use the day after the window's last day as `max` (for an end-exclusive window, its `end` date itself). `op: "in"` with a duration returns nothing on these fields.
- Report $0/blank amounts separately, and compare created timestamps: several opps created in the same second are a bulk import or migration, so "created after the action" is weak evidence for them.
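
A sketch of the `max` date rule and the small-bucket tally. `crm_max`, `summarize` and the `amount`/`created` keys are hypothetical; `summarize` takes the threshold for "several" from the caller and expects `created` as ISO strings sharing one offset.

```python
from collections import Counter
from datetime import date, timedelta


def crm_max(day, end_exclusive=False):
    """Hypothetical helper: ISO date to pass as `max` in a CRM date filter."""
    # Inclusive last day -> the day after; exclusive end -> that date itself.
    return (day if end_exclusive else day + timedelta(days=1)).isoformat()


def summarize(opps, bulk_threshold):
    """Hypothetical helper: count, sum and flag one bucket of opps."""
    priced = [o["amount"] for o in opps if o["amount"]]  # skips 0 and None
    # The first 19 characters of an ISO timestamp stop at the second.
    per_second = Counter(o["created"][:19] for o in opps)
    return {
        "count": len(opps),
        "amount": sum(priced),
        "zero_or_blank": len(opps) - len(priced),
        "bulk_created": sum(n for n in per_second.values() if n >= bulk_threshold),
    }


september_max = crm_max(date(2026, 9, 30))  # "2026-10-01"
```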

## Step 4 — Attribution

Size first: call `query_analytics` with `metrics: ["actions"]`, no `groupBy`, and the slice's filters: `personaIds` or `memberIds`, `repMetrics`, and `segmentIds` for a play. When limiting to destinations, set `repMetrics: ["recordsAddedToSep"]` and add `sepDestinations`.
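
A minimal sketch of the sizing filters and the decision they feed, using path A's 25-row pages and ~150-action ceiling. `sizing_filters` and `plan_slice` are hypothetical helpers, and treating 150 as a hard cutoff is an assumption.

```python
import math

PAGE_SIZE = 25
MAX_ACTIONS = 150  # assumption: "~150" read as a hard cutoff


def sizing_filters(rep_metrics, persona_ids=None, member_ids=None,
                   segment_ids=None, destinations=None):
    """Hypothetical helper: build `filters` for the sizing call."""
    if destinations:
        rep_metrics = ["recordsAddedToSep"]  # required with sepDestinations
    filters = {
        "personaIds": persona_ids,
        "memberIds": member_ids,
        "segmentIds": segment_ids,
        "repMetrics": list(rep_metrics),
        "sepDestinations": destinations,
    }
    return {key: value for key, value in filters.items() if value}  # drop unset


def plan_slice(action_count):
    """Hypothetical helper: pages needed, and whether path A fits as is."""
    return math.ceil(action_count / PAGE_SIZE), action_count <= MAX_ACTIONS
```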

**A. Action-first domain match** — slice up to ~150 actions (6 pages). Bigger: narrow (one rep, one segment, one month, sequence destinations only) and tell the user what was left out.
1. Rows: `metrics: ["actions"]`, `groupBy: ["action"]`, `limit` 25 (larger pages exceed the response size), follow `cursor` to the end. Only `status: "succeeded"` rows can source (`started` and `failed` can't); a contact can appear several times.
2. Domain per row: lowercase, strip any scheme, `www.` or path (`acme.com/legal` → `acme.com`). Match on `domain` (the company); use the `contactEmail` domain only when `domain` is null, and label those matches weak, since for job changers the email is often the previous employer's. Drop free-mail domains. Keep every action per domain (`startedAt`, rep, action, `status`): item 5 of this list labels from them, and the first touch reported is the earliest action that qualifies. Count the rows that have neither `domain` nor `contactEmail`.
3. Matched accounts: `list_objects` objectType `Object` with the Account `cot_`, `stringListFilter any` on its domain field (≤ 50 domains per call) **and** a nested group `{"type":"and","target":"Object","objectConfigId":"<opp cot>","targetAssocPaths":null,"clauses":[type/stage filters, created after window start]}`. Properties: name, domain field.
4. Their opps: opportunity `Object` filtered by created after window start with a nested Account group, domain `any [matched domains]`. Properties: name, stage, amount, created, close.
5. Label: **sourced** = a successful sourced action on the domain before created and within the lookback; **influenced** = any action before close; else not attributed. This is account-level: the opp is at a company the rep acted on, not necessarily from those contacts.
6. Upgrade to contact-level for the matched opps with B.1: if a contact the rep acted on (`recordId`) is on the opp, say so — that's the strongest evidence this path gives.
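
Items 2 and 5 can be sketched as below. The helper names, the caller's `is_sourced` check for the agreed sourced actions, the opp's `created`/`close` keys and the short free-mail list are the sketch's own. The helpers expect timestamps that carry an offset.

```python
from collections import defaultdict
from datetime import datetime, timedelta
from urllib.parse import urlsplit

FREE_MAIL = {"gmail.com", "outlook.com", "yahoo.com"}  # partial list


def ts(value):
    """Parse an ISO timestamp, accepting a trailing Z."""
    return datetime.fromisoformat(value.replace("Z", "+00:00"))


def normalize(raw):
    """Lowercase and strip scheme, www. and path."""
    raw = raw.strip().lower()
    # A leading // makes urlsplit treat a bare domain as the host.
    host = urlsplit(raw if "://" in raw else "//" + raw).hostname or ""
    return host[4:] if host.startswith("www.") else host


def group_rows(rows):
    """Hypothetical helper: (actions per domain, rows with no domain or email)."""
    by_domain, neither = defaultdict(list), 0
    for row in rows:
        email = row.get("contactEmail") or ""
        if row.get("domain"):
            domain, weak = normalize(row["domain"]), False
        elif "@" in email:
            domain, weak = normalize(email.rsplit("@", 1)[1]), True
        else:
            neither += 1
            continue
        if domain not in FREE_MAIL:
            by_domain[domain].append({**row, "weak": weak})
    return dict(by_domain), neither


def label(opp, actions, is_sourced, lookback=timedelta(days=90)):
    """Hypothetical helper: (label, first qualifying touch) for one opp."""
    ordered = sorted(actions, key=lambda a: ts(a["startedAt"]))
    created, close = ts(opp["created"]), ts(opp["close"])
    for action in ordered:
        in_window = created - lookback <= ts(action["startedAt"]) < created
        # Only succeeded rows can source.
        if action["status"] == "succeeded" and is_sourced(action) and in_window:
            return "sourced", action
    for action in ordered:
        if ts(action["startedAt"]) < close:
            return "influenced", action
    return "not attributed", None
```

Sorting first means the touch returned is the earliest one that qualifies for the label, not the earliest overall.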

**B. Outcome-first spot check** — ≤ 10 named opps.
1. Contacts on opps (works without action logs): `list_objects` Contact whose filter is a group with `target: "Object"`, the Opportunity Contact Role `cot_`, containing a group with `target: "Object"`, the Opportunity `cot_`, containing `stringFilter` `objectName` `eq <opp name>` (an `or` group of these for several opps; `stringListFilter` on `objectName` errors). Put the junction in explicitly; skipping it returns nothing. Names repeat ("Renewal", "Expansion"): first count opportunities with that name; if more than one matches, add the Account group (its domain) to the filter, or ask which one.
2. Only if `list_action_logs` works (test one contact; "Contact actions are not enabled" → stop here): call it with `contactId` and `since` = created − lookback, following `nextCursor` until `hasMore` is false. The sourced candidate is the earliest `succeeded` log before created whose action matches the agreed `sourced_actions`; ignore other workflow steps. Logs cover workflow sends and segment changes, not research. Expect about 2 calls per contact.
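
A sketch of item 1, reusing the group shape from A.3.

```python
def group(cot_id, clauses):
    """Nested object group in the shape shown in A.3."""
    return {"type": "and", "target": "Object", "objectConfigId": cot_id,
            "targetAssocPaths": None, "clauses": clauses}


def contacts_on_opps(role_cot, opp_cot, names):
    """Hypothetical helper: Contact filter that goes through the junction."""
    clauses = [{"type": "stringFilter", "field": "objectName",
                "params": {"op": "eq", "value": name}} for name in names]
    if len(names) > 1:
        clauses = [{"type": "or", "clauses": clauses}]
    return group(role_cot, [group(opp_cot, clauses)])
```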

**C. Correlation** — outcomes by month (Step 3) beside activity by month (`records` by `["month"]` with the sourced `repMetrics`), labelled **correlation, not attribution**. These counts include failed and in-progress sends, so label them attempts, not successful actions. A CRM lead-source field can be shown as the customer's own channel label, never as Common Room attribution. Offer path A on the top play.
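
A minimal sketch of the side-by-side view with both labels built in. `side_by_side`, the column names and reading a missing month as 0 are assumptions.

```python
def side_by_side(outcomes, attempts):
    """Hypothetical helper: month -> count dicts rendered as a markdown table."""
    lines = ["Correlation, not attribution", "",
             "| Month | Outcomes | Attempts |",
             "| --- | --- | --- |"]
    # YYYY-MM keys sort chronologically as strings.
    for month in sorted(set(outcomes) | set(attempts)):
        # Assumption: a month absent from one side counts as 0.
        lines.append(f"| {month} | {outcomes.get(month, 0)} | {attempts.get(month, 0)} |")
    return "\n".join(lines)
```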

## Step 5 — Present

1. `Definition: …` line.
2. Headline, e.g. "4 of 25 accounts the rep sequenced in September opened New Business opps afterwards ($130k open pipeline)."
3. Per-opp table: opp, domain, created, stage, amount, label, first touch (rep, action, date), days from first touch to opp.
4. Coverage: path, slice and what it excludes, actions counted (successful only), domain caveats (multiple domains per company, subsidiaries, job changers, unmatched rows), $0 amounts, bulk-created opps, test records.
5. For "is this play worth it": there's no control group, so say whether the evidence is thin or strong and what would firm it up (contact-level matches, a second month, a comparable play) rather than a yes/no.
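
The headline counts accounts, not opps, so two opps at one company count once. A sketch, assuming only opps labelled sourced feed the headline and "open pipeline" means a stage in `pipeline_stages`; the helper names and opp keys are hypothetical.

```python
from datetime import date


def headline_numbers(acted_domains, opps, pipeline_stages):
    """Hypothetical helper: (accounts with opps, accounts acted on, pipeline)."""
    acted = set(acted_domains)
    # Assumption: only sourced opps count toward the headline.
    opened = [o for o in opps if o["label"] == "sourced" and o["domain"] in acted]
    accounts = {o["domain"] for o in opened}  # one entry per company
    pipeline = sum(o["amount"] or 0 for o in opened
                   if o["stage"] in pipeline_stages)
    return len(accounts), len(acted), f"${pipeline / 1000:.0f}k"


def days_to_opp(first_touch, created):
    """Whole days from first touch to opp creation, for the per-opp table."""
    return (created - first_touch).days


gap = days_to_opp(date(2026, 9, 3), date(2026, 9, 20))  # 17
```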

## Step 6 — Save the result as a segment

Offer it when the attribution produced a list worth acting on: "accounts that opened opps after the Job Change play" (a lookalike seed for prospect) or "accounts the team sequenced that never opened one" (a re-engagement list).

1. Find the matched Account records' organizations in Common Room by domain with `commonroom_list_objects` (objectType `Organization`).
2. Name the segment after the definition, slice and window, and check for an existing segment of that name with `commonroom_list_objects`. Ask before creating: show the name and count.
3. Create the segment with `commonroom_create_segment` (entityType `organization`, no filter) and add the organizations with `commonroom_update_object`, up to 100 per call.
4. Report what was added and anything rejected, with the reason.
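
A sketch of the order of operations: check the name, confirm, create, add in batches, report. `confirm`, `create` and `add` are hypothetical stand-ins for the user prompt and the two tool calls; their signatures, `add` returning `{id: reason}` for rejections, and stopping on a name clash are assumptions.

```python
def save_segment(name, org_ids, existing_names, confirm, create, add,
                 batch_size=100):
    """Hypothetical helper: nothing is written before the user confirms."""
    org_ids = list(dict.fromkeys(org_ids))  # dedupe, keep order
    if name in existing_names:
        return {"status": "name exists"}  # assumption: stop and ask the user
    if not confirm(name, len(org_ids)):
        return {"status": "declined"}

    segment_id = create(name)
    rejected = {}
    for start in range(0, len(org_ids), batch_size):
        # Assumption: add returns {org id: reason} for rejected records.
        rejected.update(add(segment_id, org_ids[start:start + batch_size]))
    return {"status": "created",
            "added": len(org_ids) - len(rejected),
            "rejected": rejected}
```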
