---
name: watchlist
description: "Monitor the seller's accounts and champions for what changed since the last check (intent and web visits, score jumps, new people engaging, hiring and news, opportunity changes, buyers who left, champions who joined a new company), rank what needs action, and hand off the follow-up. Works as a scheduled run. Triggers on 'what changed on my accounts', 'anything new on my accounts this week', 'which of our champions changed jobs', 'watch these accounts', 'track my champions', 'what should I work on today'."
---

# Watchlist

This skill suits a scheduled run (for example, every Monday morning) as long as the scheduled task's prompt names the window.

**Company context** means what the user's company sells and who it sells to (its ICP). Load it only when a step uses it (fit, ICP or positioning), not for plain lookups. `Me.company` gives the company's name, domains and a summary; if that's empty, look the company up as an Organization, then search the web; if neither helps, ask the user once per session.
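
A minimal sketch of that fallback order, assuming each source can be wrapped as a function that returns text or nothing. The `CompanyContext` class and its parameters are hypothetical, not part of any Common Room tool.

```python
from typing import Callable, Optional, Sequence

# Assumption: each source is a zero-argument callable returning text or None.
Source = Callable[[], Optional[str]]


class CompanyContext:
    """Hypothetical helper: loads context on first use, asks the user at most once."""

    def __init__(self, sources: Sequence[Source], ask_user: Source) -> None:
        self._sources = sources  # in order: Me.company, Organization, web search
        self._ask_user = ask_user
        self._value: Optional[str] = None
        self._asked = False

    def get(self) -> Optional[str]:
        if self._value:
            return self._value  # already loaded this session
        for source in self._sources:
            self._value = source()
            if self._value:
                return self._value  # first non-empty source wins
        if not self._asked:
            self._asked = True  # never ask twice in one session
            self._value = self._ask_user()
        return self._value
```

Nothing runs until `get()` is called, so plain lookups never load the context.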

## Step 0: Define the Watchlist

Fetch the `Me` object. The watchlist is accounts, champions, or both:
- **Accounts:** default to "My Segments" or the accounts the seller owns; if they name a segment or a list of domains, use that instead.
- **Segments:** a segment in `Me.segments` holds contacts or organizations. Scope account queries with `groupSegmentId`. For contacts at those accounts, nest an Organization group (`target` "Organization") with `groupSegmentId` in the Contact filter. `memberSegmentId` only matches a segment that holds contacts, such as a champion list. If a segment-scoped query comes back empty, check the segment's `entityCount` before reporting no changes.
- **Lead score:** sort by the score the seller uses for accounts. List the scores with objectType LeadScore; ask once if it isn't obvious, and reuse it.
- **Champions:** propose what the workspace has: contacts tagged "Champion" or similar (look up tags with commonroom_list_objects, objectType Tag); a Champion or Economic Buyer Spark persona; contacts on closed-won opportunities, if Salesforce opportunities are mapped; power users by product usage; or a segment the seller names.

If the list is defined by filters, offer to save it as a segment with commonroom_create_segment so it stays current and later runs start from it (with the seller's approval). Reuse a saved watchlist segment when one exists.

Window: the last 7 days, unless the seller gives a start date. State the window in the heading. Nothing records when the last run happened, so a scheduled task's prompt should name its window (for example "since last Monday" or "the last 7 days"), matching how often it runs.
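
One way to turn those rules into dates, assuming "since last Monday" means the most recent Monday before today. `resolve_window` and its parameters are hypothetical.

```python
from datetime import date, timedelta
from typing import Optional, Tuple


def resolve_window(
    today: date,
    start: Optional[date] = None,
    since_last_monday: bool = False,
) -> Tuple[date, date]:
    """Hypothetical helper: return the (start, end) dates of the window."""
    if start is not None:
        return start, today  # a start date from the seller takes priority
    if since_last_monday:
        # Assumption: on a Monday (weekday 0), go back a full week.
        return today - timedelta(days=today.weekday() or 7), today
    return today - timedelta(days=7), today  # default: the last 7 days
```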

## Step 1: Account Changes

Check commonroom_get_catalog for the fields the workspace has; never guess them. Don't look accounts up one at a time. Run one commonroom_list_objects query per kind of change, scoped to the whole watchlist (its segment with `groupSegmentId` or `memberSegmentId`, or its domains with `companyWebsite`) and to the window:

| Change | Query |
|---|---|
| Visits to high-intent pages (pricing, docs, security, integrations) | Organizations with `groupWebVisitLastSeen` in the window, filtered by `groupWebVisitPagesViewed` for those pages. The result carries no visit date, so report these as "visited [pages] in the window" rather than with a date |
| New contacts engaging, especially senior titles or a buying role the account lacked | Contacts at watchlist accounts (a nested Organization group with `groupSegmentId` or `companyWebsite`) with `memberLastActivity` or `memberWebVisitLastSeen` in the window, requesting `recentActivities` for dated activity. Contact results carry no visit date, so report a web visit as "visited in the window" |
| A champion or buyer leaving, or joining a new company | Contacts in the champion set from Step 0 (its tag with `memberLabelId`, or a contact segment that isn't defined by current company, with `memberSegmentId`) with `memberJobChangedAt` in the last 90 days, requesting `currentCompany`, `previousCompany` and `jobChangeDate` in properties (they aren't returned by default). Never scope this query by the watched accounts: a contact who left no longer matches their old company. With no champion set, departures can't be found; say so. Step 2 reuses these results |
| Hiring, funding and news | **Hiring:** Organizations with a nested `"JobOpening"` group (`jobOpeningFirstSeen` in the window), sorted by the lead score from Step 0. Don't request `recentJobOpenings`; it carries full job descriptions. For the top 10 accounts, read postings with a JobOpening query (`organizationId` `eq` that account, sorted by `firstSeenAt` descending, limit 5), which leaves descriptions out. **News:** Organizations with a nested `"NewsItem"` group (`newsPublishedAt` in the window), sorted by the same lead score; don't request `recentNews` across many accounts (about 5KB per account). For the top 10 accounts, read articles with a NewsItem query (`organizationId` `eq` that account, sorted by `publishedAt` descending, limit 5). List matching accounts beyond the top 10 by name as "hiring in the window" or "in the news in the window", and say how many weren't read in detail |
| Score or intent jumps; opportunity stage or amount changes | Report these only where a dated activity or signal in the window shows them |
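
The hiring and news row works in two stages: one watchlist-wide query, then detail lookups for the top 10 accounts only. A sketch of the second stage, assuming the accounts arrive sorted by lead score with `id` and `name` keys. The object types, sort fields and limits come from the table; `plan_detail_lookups` is hypothetical.

```python
from typing import List, Tuple

DETAIL_ACCOUNTS = 10
ITEMS_PER_ACCOUNT = 5
# kind -> (object type, date field to sort by)
DETAIL = {
    "hiring": ("JobOpening", "firstSeenAt"),
    "news": ("NewsItem", "publishedAt"),
}


def plan_detail_lookups(kind: str, accounts: List[dict]) -> Tuple[List[tuple], List[str]]:
    """Hypothetical helper: detail lookups for the top accounts, names for the rest."""
    object_type, sort_field = DETAIL[kind]
    top, rest = accounts[:DETAIL_ACCOUNTS], accounts[DETAIL_ACCOUNTS:]
    lookups = [
        # (object type, organizationId to match with eq, field to sort by descending, limit)
        (object_type, account["id"], sort_field, ITEMS_PER_ACCOUNT)
        for account in top
    ]
    # Accounts past the top 10 are listed by name and not read in detail.
    return lookups, [account["name"] for account in rest]
```

The length of the second return value is the number to report as not read in detail.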

Add `"recordCount"` to each query's properties for the total, and fetch at most the top 50 rows, sorted by the lead score from Step 0 (Organization queries can't sort by date). Without a score, say the rows aren't ranked. When more than 50 rows match, say how many were left out and offer to narrow the watchlist (one segment, or only the accounts the seller owns). Apart from the hiring and news detail lookups for the top 10 accounts, never fall back to one query per account.
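
A small sketch of the caveats to attach to each query's results, assuming `recordCount` has been read as an integer. `coverage_notes` and the note wording are hypothetical.

```python
from typing import List

ROW_CAP = 50


def coverage_notes(record_count: int, has_lead_score: bool) -> List[str]:
    """Hypothetical helper: what to tell the seller about one query's coverage."""
    notes = []
    if not has_lead_score:
        notes.append("Rows aren't ranked.")
    left_out = record_count - ROW_CAP  # positive only when more than 50 rows match
    if left_out > 0:
        notes.append(f"{left_out} matches left out; offer to narrow the watchlist.")
    return notes
```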

Only report changes the data shows, each with its date where the result carries one. Scores and CRM fields come back as current values with no history, so never present one as old → new. Call it a change only when a dated activity or signal in the window shows it; otherwise show the current value as context.
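
A sketch of that rule for one score or CRM field, assuming the dates of the activities or signals that show the change are already collected and that the window includes both end dates. `describe_field` and its output wording are hypothetical.

```python
from datetime import date
from typing import Iterable


def describe_field(
    label: str,
    current_value: object,
    signal_dates: Iterable[date],
    start: date,
    end: date,
) -> str:
    """Hypothetical helper: a change needs dated evidence; there is no old value."""
    # Assumption: the window is inclusive at both ends.
    in_window = [d for d in signal_dates if start <= d <= end]
    if in_window:
        # Cite the latest signal in the window as the date of the change.
        return f"{label} changed on {max(in_window).isoformat()}; now {current_value}"
    return f"{label}: {current_value} (current value, context only)"
```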

## Step 2: Champion Moves

1. **Find the moves** in the `memberJobChangedAt` results from Step 1; `previousCompany` and `currentCompany` give the old and new company. Keep name, previous company, new company and domain, new title, and `jobChangeDate`. `jobChangeDate` is the month the new role started, not when the move was detected; detection often comes weeks or months later, which is why the query looks back 90 days. Report every move as "role started [Month YYYY]", newest first, and never call one new or recent. A scheduled task's prompt can list moves already reported so later runs skip them. Never infer a move from a title alone.
2. **Check the new company.** If it is in Common Room, get its owner, segments, customer status and any open opportunity. If it isn't, find it in Prospector (`ProspectorCompany`, `groupWebsite` `eq` its domain from `currentCompany`, requesting `description`, `employees`, `revenueRange`, `subIndustry`, `technologies` and `location`). Rate fit Strong, Possible or Poor against the company context and the seniority of the new title, naming the fields that decided it.
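
A sketch of the reporting rules for moves, assuming `jobChangeDate` has been parsed into a date and that a move already reported is identified by contact name and new company. `Move` and `report_moves` are hypothetical.

```python
from dataclasses import dataclass
from datetime import date
from typing import Iterable, List, Set, Tuple


@dataclass
class Move:
    """Hypothetical record holding the fields kept for each move."""
    name: str
    previous_company: str
    new_company: str
    new_domain: str
    new_title: str
    role_started: date  # assumption: jobChangeDate parsed to a date


def report_moves(moves: Iterable[Move], reported: Set[Tuple[str, str]]) -> List[str]:
    # Assumption: (name, new company) identifies a move listed in the prompt.
    pending = [m for m in moves if (m.name, m.new_company) not in reported]
    pending.sort(key=lambda m: m.role_started, reverse=True)  # newest first
    return [
        f"{m.name}: {m.previous_company} to {m.new_company}, {m.new_title}, "
        f"role started {m.role_started:%B %Y}"  # month only, never "new" or "recent"
        for m in pending
    ]
```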

## Step 3: Rank and Present

Lead with the three to five changes most worth acting on, ranked by recency, signal strength, fit and deal stage.

```
## Watchlist — [window]

### Act on these
| # | Account / Contact | What changed | When | Why it matters | Next step |
|---|---|---|---|---|---|

### Champion moves
| Contact | From | To | New title | Role started | Fit | Next step |
|---|---|---|---|---|---|---|

### Also changed
[One line per account with a smaller change]

**No change:** [N] accounts, [N] champions (omit when any query hit the 50-row cap; the count can't be worked out then)
```
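
One way to split the rows between "Act on these" and "Also changed" and to build the closing line. This skill names the four ranking factors but not their weights, so the equal weighting, the numeric ratings and both helpers are assumptions.

```python
from typing import List, Optional, Tuple

FACTORS = ("recency", "signal_strength", "fit", "deal_stage")


def split_changes(changes: List[dict], lead: int = 5) -> Tuple[List[dict], List[dict]]:
    """Hypothetical helper: returns (act on these, also changed)."""
    # Assumption: every factor is rated on the same scale and weighted equally.
    ranked = sorted(changes, key=lambda c: sum(c[f] for f in FACTORS), reverse=True)
    return ranked[:lead], ranked[lead:]


def no_change_line(accounts: int, champions: int, any_query_capped: bool) -> Optional[str]:
    """Hypothetical helper: None means omit the line."""
    if any_query_capped:
        return None  # rows were left out, so the count can't be worked out
    return f"**No change:** {accounts} accounts, {champions} champions"
```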

Next steps:
- **Intent or engagement spike:** research the account (account-research) or draft outreach to the person engaging (compose-outreach)
- **A buyer or champion left:** add a note on the account and check the buying committee (account-research)
- **Champion moved, Strong fit, not a customer:** save them and the new company, then enroll in a champion-moved sequence (contact-actions)
- **Champion moved to a customer or an account with an open opportunity:** tell the owner; don't enroll the champion in a sequence without them
- **Champion moved, Possible fit:** save and add to a "Champions — moved" segment for review
- **Several contacts showing the same signal:** enroll them or push them to a call list (contact-actions)
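
The champion-move cases can overlap, so here is a sketch of one order to check them in. It assumes the owner case takes priority over fit, and it returns nothing for Poor fit because the list gives no step for it. `next_step_for_move` is hypothetical.

```python
from typing import Optional


def next_step_for_move(
    fit: str, is_customer: bool, has_open_opportunity: bool
) -> Optional[str]:
    """Hypothetical helper: pick the next step for a moved champion."""
    if is_customer or has_open_opportunity:
        # Assumption: checked first, so no sequence starts without the owner.
        return "tell the owner"
    if fit == "Strong":
        return "save, then enroll in a champion-moved sequence (contact-actions)"
    if fit == "Possible":
        return "save and add to the review segment"
    return None  # Poor fit: no step is listed
```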

## Step 4: Write What's Approved

Write only the rows the seller picks, after they approve what will be written, and report what was written and anything rejected, with the reason:
- Update a moved champion's title and company with commonroom_update_object, or create them with commonroom_create_object; save the new company if it isn't in Common Room.
- Add contacts or accounts to a segment with commonroom_update_object; create the segment with commonroom_create_segment if needed.
- Add a note on an account that lost a champion with commonroom_create_object (objectType Note, organizationId), saying only what the data shows, with dates.
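
A minimal sketch of the approval gate around these writes. It assumes each row has an `id` and that `write` stands in for whichever commonroom tool the row needs, returning `None` on success or the rejection reason; both are hypothetical.

```python
from typing import Callable, Dict, Iterable, List, Optional, Set, Tuple


def write_approved(
    rows: Iterable[dict],
    approved_ids: Set[str],
    write: Callable[[dict], Optional[str]],  # assumption: None or a rejection reason
) -> Tuple[List[str], Dict[str, str]]:
    """Hypothetical helper: returns (written ids, rejected id -> reason)."""
    written: List[str] = []
    rejected: Dict[str, str] = {}
    for row in rows:
        if row["id"] not in approved_ids:
            continue  # rows the seller didn't pick are never written
        reason = write(row)
        if reason is None:
            written.append(row["id"])
        else:
            rejected[row["id"]] = reason  # keep going and report it at the end
    return written, rejected
```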

Sequences, call lists and CRM exports go through contact-actions.
