---
name: weekly-prep-brief
description: "Generate a comprehensive weekly briefing for all external calls in the next 7 days. Triggers on 'weekly prep brief', 'prepare my week', 'what calls do I have this week', 'Monday prep', or any weekly planning request."
---

# Weekly Prep Brief

## Briefing Process

### Step 1: Get the Week's External Meetings

**Option A — Calendar connected:**
Use the `~~calendar` connector to fetch all meetings in the next 7 days (or a range the user specifies). Keep only external meetings, meaning those with at least one attendee from outside your organization. Discard internal-only meetings, including one-on-ones with colleagues and recurring internal syncs.

For each external meeting, note the company, the date and time, and the external attendees' names and emails.
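
A minimal sketch of this filter, assuming an attendee counts as external when their email domain differs from the organization's. `ORG_DOMAIN`, the `Attendee` and `Meeting` shapes, the function names, and the sample events are all hypothetical; the `~~calendar` connector's real response format may differ.

```python
from dataclasses import dataclass
from datetime import datetime, timedelta

ORG_DOMAIN = "example.com"  # Assumption: hypothetical domain of your organization


@dataclass
class Attendee:  # Assumption: hypothetical shape, not the connector's schema
    name: str
    email: str


@dataclass
class Meeting:  # Assumption: hypothetical shape, not the connector's schema
    title: str
    start: datetime
    attendees: list[Attendee]


def external_attendees(meeting: Meeting) -> list[Attendee]:
    """Return attendees whose email domain is not the organization's."""
    return [
        a for a in meeting.attendees
        if a.email.rsplit("@", 1)[-1].lower() != ORG_DOMAIN
    ]


def external_meetings(meetings: list[Meeting], now: datetime, days: int = 7) -> list[Meeting]:
    """Keep meetings that start inside the window and have an external attendee."""
    end = now + timedelta(days=days)
    return [m for m in meetings if now <= m.start < end and external_attendees(m)]


# Fictional sample events
me = Attendee("Rep", "rep@example.com")
guest = Attendee("Jane Doe", "jane@acme.test")
events = [
    Meeting("Team sync", datetime(2025, 3, 3, 9, 0), [me]),
    Meeting("Acme call", datetime(2025, 3, 4, 10, 0), [me, guest]),
    Meeting("Acme follow-up", datetime(2025, 3, 20, 10, 0), [me, guest]),
]
kept = external_meetings(events, now=datetime(2025, 3, 3, 8, 0))
print([m.title for m in kept])  # ['Acme call']
```

A single-domain check is a simplification: subsidiary domains or room resources could be misread as external, so an allow-list of internal domains may be needed.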

**Option B — No calendar connected:**
Ask the user: "To build your weekly prep brief, I'll need your upcoming external calls. Please list them: company name, date/time, and attendee names."

### Step 2: Confirm the Meeting List

Before researching, show the user the meetings found (company, day, time, attendees) and ask whether any are missing or should be excluded.
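
One way to make the confirmation easy to answer is a numbered list, so the user can exclude meetings by number. This is a sketch under that assumption; the dictionary keys, helper names, and sample meetings are hypothetical.

```python
from datetime import datetime

# Assumption: hypothetical meeting records with fictional sample values
meetings = [
    {"company": "Acme", "start": datetime(2025, 3, 3, 10, 0), "attendees": ["Jane Doe"]},
    {"company": "Globex", "start": datetime(2025, 3, 4, 14, 30), "attendees": ["Sam Lee", "Ana Ruiz"]},
]


def confirmation_lines(meetings: list[dict]) -> list[str]:
    """Format each meeting as 'number. company, day time, attendees'."""
    return [
        f"{i}. {m['company']}, {m['start']:%a %H:%M}, {', '.join(m['attendees'])}"
        for i, m in enumerate(meetings, start=1)
    ]


def apply_exclusions(meetings: list[dict], excluded: set[int]) -> list[dict]:
    """Drop the meetings whose 1-based list numbers the user excluded."""
    return [m for i, m in enumerate(meetings, start=1) if i not in excluded]


print("\n".join(confirmation_lines(meetings)))
confirmed = apply_exclusions(meetings, excluded={1})  # user removed item 1
```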

### Step 3: Research Each Meeting

For each confirmed meeting, run the following, in parallel where possible:
1. **Account research:** build an account snapshot using the account-research skill
2. **Contact research:** build a profile for each external attendee using the contact-research skill
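
The two lookups run in parallel where possible. A minimal sketch using a thread pool follows; `research_account` and `research_contact` are hypothetical stand-ins for the two skills, and the worker count is an arbitrary assumption.

```python
from concurrent.futures import ThreadPoolExecutor


def research_account(company: str) -> dict:
    """Hypothetical stand-in for the account-research skill."""
    return {"company": company}


def research_contact(name: str) -> dict:
    """Hypothetical stand-in for the contact-research skill."""
    return {"name": name}


def research_meetings(meetings: list[dict]) -> list[dict]:
    """Submit every lookup first, then collect results in meeting order."""
    with ThreadPoolExecutor(max_workers=8) as pool:  # Assumption: 8 workers
        pending = [
            (
                m,
                pool.submit(research_account, m["company"]),
                [pool.submit(research_contact, n) for n in m["attendees"]],
            )
            for m in meetings
        ]
        # result() blocks until that lookup finishes and re-raises its error, if any
        return [
            {"meeting": m, "account": acct.result(), "contacts": [c.result() for c in cs]}
            for m, acct, cs in pending
        ]


# Fictional sample input
research = research_meetings([
    {"company": "Acme", "attendees": ["Jane Doe"]},
    {"company": "Globex", "attendees": ["Sam Lee", "Ana Ruiz"]},
])
```

Submitting all lookups before reading any result keeps one slow account from delaying the start of the others.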

Then run a recency check for each company, treating it as secondary to the Common Room data: search `"[company name]" news` for the last 7 days and, for executive attendees, search their names for recent posts or interviews. Include only noteworthy findings (funding, leadership changes, major press).
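
The recency check can be sketched as two small steps: build the queries, then filter what comes back. The `is_executive` flag, the `category` and `published` fields, and the sample findings are assumptions; in practice, classifying a finding is a judgment call rather than a field the search returns.

```python
from datetime import date, timedelta

# Assumption: hypothetical labels for the noteworthy categories
NOTEWORTHY = {"funding", "leadership change", "major press"}


def build_queries(company: str, attendees: list[dict]) -> list[str]:
    """Return the company news query plus one name query per executive."""
    queries = [f'"{company}" news']
    queries += [a["name"] for a in attendees if a["is_executive"]]  # hypothetical flag
    return queries


def keep_noteworthy(findings: list[dict], today: date, days: int = 7) -> list[dict]:
    """Keep findings in a noteworthy category published within the last `days` days."""
    cutoff = today - timedelta(days=days)
    return [
        f for f in findings
        if f["category"] in NOTEWORTHY and cutoff <= f["published"] <= today
    ]


# Fictional sample input
queries = build_queries("Acme", [
    {"name": "Jane Doe", "is_executive": True},
    {"name": "Sam Lee", "is_executive": False},
])
news = keep_noteworthy([
    {"title": "New round", "category": "funding", "published": date(2025, 3, 1)},
    {"title": "Old round", "category": "funding", "published": date(2025, 1, 10)},
    {"title": "Blog post", "category": "other", "published": date(2025, 3, 2)},
], today=date(2025, 3, 3))
print(queries)  # ['"Acme" news', 'Jane Doe']
```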

Research high-priority accounts (large accounts, or those with an open opportunity or renewal risk) at full depth; limit lower-priority or short meetings to 3–4 bullets each.
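
A minimal sketch of this depth rule. The size and duration thresholds and the account fields are hypothetical, and the rule does not say what happens when a high-priority account has a short meeting, so the sketch exposes that choice as an assumed `priority_wins` flag.

```python
LARGE_ACCOUNT_EMPLOYEES = 1000  # Assumption: hypothetical cutoff for "large"
SHORT_MEETING_MINUTES = 15      # Assumption: hypothetical cutoff for "short"


def research_depth(account: dict, minutes: int, priority_wins: bool = True) -> str:
    """Return 'full' for full-depth research or 'brief' for 3-4 bullets."""
    high_priority = (
        account["employees"] >= LARGE_ACCOUNT_EMPLOYEES  # hypothetical fields
        or account["open_opportunity"]
        or account["renewal_risk"]
    )
    if not high_priority:
        return "brief"
    # Assumption: priority overrides a short slot unless the caller opts out
    if minutes <= SHORT_MEETING_MINUTES and not priority_wins:
        return "brief"
    return "full"


# Fictional sample accounts
at_risk = {"employees": 50, "open_opportunity": False, "renewal_risk": True}
quiet = {"employees": 50, "open_opportunity": False, "renewal_risk": False}
print(research_depth(at_risk, minutes=15))  # full
print(research_depth(quiet, minutes=60))    # brief
```

Where `references/briefing-guide.md` defines prioritization differently, its logic takes precedence over these assumed thresholds.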

### Step 4: Synthesize the Weekly Brief

Compile one document sorted by meeting date and time. Open with a week overview that flags accounts with urgent signals (at risk, trial expiring, expansion opportunity) and meetings that need special preparation or executive involvement, and that states the number of external calls and their estimated total time.
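
The sorting and overview can be sketched as below, assuming each meeting record carries a start time, a duration, a set of signals, and a special-preparation flag, and that estimated time means the sum of scheduled durations. All field names and sample values are hypothetical.

```python
from datetime import datetime

URGENT_SIGNALS = {"at risk", "trial expiring", "expansion opportunity"}


def week_overview(meetings: list[dict]) -> dict:
    """Sort meetings chronologically and collect the overview items."""
    ordered = sorted(meetings, key=lambda m: m["start"])  # hypothetical fields throughout
    return {
        "order": [m["company"] for m in ordered],
        # Set intersection is non-empty when any signal is urgent
        "urgent": [m["company"] for m in ordered if m["signals"] & URGENT_SIGNALS],
        "special_prep": [m["company"] for m in ordered if m["special_prep"]],
        "call_count": len(ordered),
        # Assumption: estimated time is the sum of scheduled durations
        "hours": sum(m["minutes"] for m in ordered) / 60,
    }


# Fictional sample meetings, deliberately out of order
overview = week_overview([
    {"company": "Globex", "start": datetime(2025, 3, 4, 14, 30), "minutes": 30,
     "signals": {"trial expiring"}, "special_prep": False},
    {"company": "Acme", "start": datetime(2025, 3, 3, 10, 0), "minutes": 60,
     "signals": set(), "special_prep": True},
])
print(overview["order"], overview["hours"])  # ['Acme', 'Globex'] 1.5
```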

## Output Format

```
# Weekly Prep Brief — Week of [Date]

## Week Overview
[2–4 bullets: key themes, flagged priorities, call count]

---

## [Monday / Tuesday / etc.]

### [Company Name] — [Time]
**Attendees:** [Names and titles]
**Meeting type:** [Discovery / QBR / Renewal / Expansion / etc. — say if inferred]

**Company Snapshot**
[4–5 bullets: account status, top signals, recent activity]

**Attendee Profiles**
- **[Name]** ([Title]): [2–3 bullets on their signals, persona, conversation angle]
- [Repeat per attendee]

**Top Signals This Week**
[2–3 most relevant signals for this specific call]

**This Week's News** [If notable news found]
[Only genuinely noteworthy findings — funding, leadership changes, major press]

**Recommended Objectives**
[1–2 sentences: what to accomplish in this meeting]

---

[Repeat per meeting, sorted by date/time]
```

**Sparse data:** when Common Room returns little for a meeting's account or attendees, mark that meeting "Limited Data", show only what was returned plus any web findings, and state what's missing so the rep can check before the call. Don't pad empty template sections with guesses; every fact must come from a tool call.
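
A minimal sketch of this rule, assuming "little" means at least one of the data-backed template sections came back empty. That threshold, the `render_sections` helper, and the sample values are hypothetical.

```python
# Section names from the template that depend on Common Room results
DATA_SECTIONS = ["Company Snapshot", "Attendee Profiles", "Top Signals This Week"]


def render_sections(results: dict[str, list[str]], web_findings: list[str]) -> list[str]:
    """Hypothetical helper: emit only returned facts and name the gaps."""
    missing = [s for s in DATA_SECTIONS if not results.get(s)]
    # Assumption: any empty section marks the meeting as Limited Data
    lines = ["**Limited Data**"] if missing else []
    for section in DATA_SECTIONS:
        if section not in missing:
            lines.append(f"**{section}**")
            lines += [f"- {fact}" for fact in results[section]]
    if web_findings:
        lines.append("**This Week's News**")
        lines += [f"- {fact}" for fact in web_findings]
    if missing:
        lines.append("Missing: " + ", ".join(missing))
    return lines


# Fictional sample: only one section returned data
lines = render_sections({"Company Snapshot": ["Trial account"]}, web_findings=[])
print("\n".join(lines))
```

Empty sections are omitted and listed as missing rather than printed with placeholder text, so nothing in the output can be mistaken for a researched fact.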

## Reference Files

- **`references/briefing-guide.md`**: guidelines for structuring briefings, prioritizing meetings, and handling edge cases such as cancelled meetings and new accounts with no data
