# Weekly Prep Brief — Structure and Edge Cases

## Briefing Depth Guidelines

Calibrate research depth based on account type:

| Account Type | Depth |
|-------------|-------|
| Strategic account (large, high ARR) | Full — account + all attendees |
| Active opportunity (open deal) | Full — with emphasis on deal signals |
| Renewal within 90 days | Full — with emphasis on risk/health signals |
| Mid-market customer, routine call | Standard — abbreviated account + key attendee |
| Small account, quick check-in | Minimal — 3-4 bullets, single attendee |
| Brand-new prospect (first meeting) | Full contact + account research, since first impressions matter |
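
The table above can be read as a small decision rule. This is a minimal sketch, assuming a hypothetical `Meeting` record and `briefing_depth` helper (neither is a Common Room object). The table does not say what happens when several rows match, so the sketch also assumes that any "Full" row wins, that the focus areas of matching rows are combined, and that an unmatched meeting falls back to "Standard".

```python
from dataclasses import dataclass
from typing import List, Optional, Tuple


@dataclass
class Meeting:
    # Hypothetical fields, chosen for illustration only.
    is_strategic: bool = False
    has_open_deal: bool = False
    days_to_renewal: Optional[int] = None
    is_first_meeting: bool = False
    segment: str = "mid-market"  # assumed values: "mid-market" or "small"


def briefing_depth(meeting: Meeting) -> Tuple[str, List[str]]:
    """Return (depth, focus areas) for one meeting."""
    focus = []
    if meeting.is_strategic:
        focus.append("account + all attendees")
    if meeting.has_open_deal:
        focus.append("deal signals")
    if meeting.days_to_renewal is not None and 0 <= meeting.days_to_renewal <= 90:
        focus.append("risk/health signals")
    if meeting.is_first_meeting:
        focus.append("contact + account")

    # Assumption: any "Full" row overrides the segment-based rows.
    if focus:
        return "Full", focus
    if meeting.segment == "small":
        return "Minimal", ["3-4 bullets, single attendee"]
    # Assumption: "Standard" is the fallback when nothing else matches.
    return "Standard", ["abbreviated account + key attendee"]
```

Under these assumptions, a small account with a renewal 60 days out still gets a full brief focused on risk and health signals.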

## Week Overview Priorities

Flag these situations prominently at the top of the brief:

- Trial expiring within 7 days, renewal due within 30 days, or churn risk signals detected
- Open critical support tickets or unresolved escalations
- Expansion signals worth raising in the call
- Executive stakeholder or new champion attending
- Recent job change by a champion, or competitive signals in the account
- Recent company funding, product milestone, or strong community advocacy (use as opener)
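
One way these priorities could be checked per account is sketched here. The dictionary keys, signal names, flag labels, and the `within` and `overview_flags` helpers are all hypothetical; only the 7-day and 30-day windows and the six groupings come from the list. The sketch also assumes both windows are inclusive and ignore dates already in the past.

```python
from datetime import date
from typing import List, Optional

# Hypothetical signal names, grouped in the same order as the priority list.
SIGNAL_GROUPS = [
    ("Support issue", {"critical_ticket", "unresolved_escalation"}),
    ("Expansion", {"expansion"}),
    ("Key attendee", {"executive_attending", "new_champion_attending"}),
    ("Champion or competitor change", {"champion_job_change", "competitor"}),
    ("Opener", {"funding", "product_milestone", "community_advocacy"}),
]


def within(deadline: Optional[date], today: date, days: int) -> bool:
    """True if deadline falls between today and today + days (assumed inclusive)."""
    return deadline is not None and 0 <= (deadline - today).days <= days


def overview_flags(account: dict, today: date) -> List[str]:
    """Return the flags to show at the top of the brief for one account."""
    signals = set(account.get("signals", []))  # hypothetical key
    flags = []
    if (
        within(account.get("trial_end"), today, 7)
        or within(account.get("renewal_date"), today, 30)
        or "churn_risk" in signals
    ):
        flags.append("Trial, renewal, or churn risk")
    # Add one flag per group that shares at least one signal with the account.
    flags.extend(label for label, names in SIGNAL_GROUPS if names & signals)
    return flags
```

Passing `today` in as an argument, rather than reading the clock inside the function, keeps the date windows easy to check.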

## Edge Cases

- **No Common Room data:** State the gap explicitly, run external web research, and recommend that the rep check with their team for offline context.
- **Multiple meetings with the same company:** Research the account once, share that research across the meetings, and differentiate each brief by attendees and objectives.
- **7+ meetings in a week:** Ask whether to prioritize full research for specific accounts or run abbreviated prep for all; default to full research for strategic accounts.
- **Same-day meeting:** Skip confirmation, produce a compressed version (company snapshot + top signals + 1-2 talking points), and mark it as "[Quick Prep]".
- **Cancelled meetings:** Exclude silently; if status is unclear, include with "[Status unclear — confirm this meeting is still on.]"
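
The calendar-related edge cases (cancellations, unclear status, same-day meetings, repeated companies, and the 7+ threshold) could be applied in one pass before any research starts. This is a rough sketch: the `plan_week` helper, the meeting keys, and the status values are hypothetical, and it assumes that cancelled meetings do not count toward the 7+ threshold.

```python
from datetime import date
from typing import Dict, List

QUICK_PREP = "[Quick Prep]"
STATUS_UNCLEAR = "[Status unclear \u2014 confirm this meeting is still on.]"


def plan_week(meetings: List[dict], today: date) -> dict:
    """Group meetings by company and attach the edge-case labels."""
    by_company: Dict[str, List[dict]] = {}
    for meeting in meetings:
        # Hypothetical status values: "confirmed", "cancelled", anything else is unclear.
        if meeting["status"] == "cancelled":
            continue  # excluded silently
        labels = []
        if meeting["status"] != "confirmed":
            labels.append(STATUS_UNCLEAR)
        if meeting["date"] == today:
            labels.append(QUICK_PREP)
        # Grouping by company lets account research run once per company.
        by_company.setdefault(meeting["company"], []).append({**meeting, "labels": labels})

    # Assumption: only non-cancelled meetings count toward the threshold.
    total = sum(len(group) for group in by_company.values())
    return {"by_company": by_company, "ask_about_priorities": total >= 7}
```

When `ask_about_priorities` is true, the rep would be asked to choose between full research for specific accounts and abbreviated prep for all.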
